# Manage your listing after publishing
Source: https://claude.com/docs/connectors/building/after-publishing

Update your MCP server, plugin, and directory listing after publication, keep your listing URL stable, and delist when you need to.

Once your connector or plugin is listed in the directory, you keep it current from the same developer portal you submitted from, at [claude.ai/directory/manage](https://claude.ai/directory/manage).

This page is for the developer who owns a published listing.

> [!NOTE]
>
> If your submission isn't live yet, see [Track your directory submission](/docs/directory/submission-status), which explains what each status in the portal means and who acts next.

You can [update what you've published](#update-a-published-connector-or-plugin), [track how a published plugin is used](#track-published-plugin-usage), [share your listing's permanent URL](#directory-listing-urls-are-permanent), or [delist](#delist-a-connector-or-plugin).

## Update a published connector or plugin

You don't need to resubmit to Anthropic to change a listed MCP server's tools or a listed plugin's files.

### MCP server changes

To add, change, or remove tools, deploy the change to your server. The tool names shown on your directory listing are part of the listing details, so update them with a [listing edit](/docs/connectors/building/managing-your-listing#edit-your-listing), which a reviewer approves.
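
Because a deploy doesn't update the tool names on your listing, it can help to compare the two after each release. This is a minimal sketch, assuming you collect both lists yourself (for example, the deployed names from your server's MCP `tools/list` response and the listed names from the portal). The `listing_drift` helper and the tool names are hypothetical.

```python
def listing_drift(deployed_tools: list[str], listed_tools: list[str]) -> dict[str, list[str]]:
    """Hypothetical helper: report which tool names a listing edit should add or remove."""
    deployed, listed = set(deployed_tools), set(listed_tools)
    return {
        "add": sorted(deployed - listed),     # served by the server, missing from the listing
        "remove": sorted(listed - deployed),  # still on the listing, no longer served
    }


# Hypothetical tool names, for illustration only.
deployed = ["search_docs", "create_ticket", "close_ticket"]
listed = ["search_docs", "create_ticket", "list_tickets"]

print(listing_drift(deployed, listed))
# {'add': ['close_ticket'], 'remove': ['list_tickets']}
```

A renamed tool appears once in each list. If both lists are empty, the listed tool names already match the server.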

### Plugin changes

To update a listed plugin, push to the branch or tag the directory tracks for it. The directory picks up the new commit, runs the same validation and security scan as for your first submission, and shows the result as a new version on the plugin's page in the portal. If you set `version` in `plugin.json`, increase it with each release, because installed copies use it to detect that an update exists.
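
One way to avoid forgetting the version change is to script it as a release step. This is a minimal sketch, assuming your `version` value is three dot-separated integers (`MAJOR.MINOR.PATCH`) with no suffix. The `bump_patch` helper and the sample manifest are hypothetical.

```python
import json
import tempfile
from pathlib import Path


def bump_patch(manifest_path: Path) -> str:
    """Hypothetical helper: increment the patch number in plugin.json and return the new version."""
    manifest = json.loads(manifest_path.read_text(encoding="utf-8"))
    # Assumption: version is MAJOR.MINOR.PATCH; any other format raises ValueError.
    major, minor, patch = (int(part) for part in manifest["version"].split("."))
    manifest["version"] = f"{major}.{minor}.{patch + 1}"
    # Write the manifest back with its other fields unchanged.
    manifest_path.write_text(
        json.dumps(manifest, indent=2, ensure_ascii=False) + "\n", encoding="utf-8"
    )
    return manifest["version"]


# Try it on a throwaway, hypothetical manifest instead of a real one.
with tempfile.TemporaryDirectory() as tmp:
    path = Path(tmp) / "plugin.json"
    path.write_text('{"name": "example-plugin", "version": "1.4.9"}', encoding="utf-8")
    print(bump_patch(path))  # 1.4.10
```

Commit the updated `plugin.json` together with your other changes so the version on the tracked branch or tag matches what you released.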

A version that fails validation or the security scan, or that is held for a reviewer, doesn't take your listing down: the directory keeps serving the last published version until a newer one is published. [Submit a plugin](/docs/plugins/submit#update-a-published-plugin) covers how the directory finds new commits, how to have GitHub notify it on push, and how to change the tracked branch or tag.
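
The rule for which version users get can be modeled as "the newest published version wins." This sketch only illustrates that rule and is not the directory's implementation. The `Version` type, the `served_version` function, and the status strings are hypothetical, and it assumes the history is ordered oldest to newest.

```python
from dataclasses import dataclass
from typing import Optional


@dataclass
class Version:
    """Hypothetical record of one version the directory picked up."""
    number: str
    status: str  # hypothetical values: "published", "failed", or "held"


def served_version(history: list[Version]) -> Optional[str]:
    """Return the newest published version, or None if nothing was published."""
    # Assumption: history is ordered oldest to newest, so walk it backward.
    for version in reversed(history):
        if version.status == "published":
            return version.number
    return None


history = [
    Version("1.0.0", "published"),
    Version("1.1.0", "failed"),  # skipped: did not pass
    Version("1.1.1", "held"),    # skipped: waiting for a reviewer
]
print(served_version(history))  # 1.0.0
```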

### Listing details

For a connector, edit your description, categories, icon, and other listing details from the developer portal at [claude.ai/directory/manage](https://claude.ai/directory/manage). See [Manage your directory listing](/docs/connectors/building/managing-your-listing) for what you can edit directly and which changes require review.

A plugin listing's name and short description come from the `plugin.json` and README of the version that's live. To change them, edit those files and publish a new version, as [Plugin changes](#plugin-changes) describes. If an Anthropic reviewer edited either field during review, the listing keeps the reviewer's text.

From the plugin's **Settings** tab in the developer portal, you can change which surfaces the plugin is listed on, your contact email, and your answer about whether the plugin collects or transmits user data.
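
The precedence between your files and a reviewer's edits can be sketched as a field-by-field override. This is an illustration only, assuming each field is overridden independently. The `listing_text` function, the field names, and the sample values are hypothetical.

```python
def listing_text(live_version: dict[str, str], reviewer_edits: dict[str, str]) -> dict[str, str]:
    """Hypothetical model: a reviewer's text replaces the live version's text for that field."""
    # Later entries win, so any field a reviewer edited overrides the live value.
    return {**live_version, **reviewer_edits}


# Hypothetical values taken from the live version's plugin.json and README.
live = {"name": "Example Plugin", "short_description": "My new wording"}
# Assumption: the reviewer edited only the short description.
edits = {"short_description": "Reviewer wording"}

print(listing_text(live, edits))
# {'name': 'Example Plugin', 'short_description': 'Reviewer wording'}
```

In this example, publishing a new version could change the name, while the short description would stay as the reviewer wrote it.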

## Track published plugin usage

A published plugin's page in the developer portal has a **Usage** tab. Use the tab to see how many accounts install and use the plugin, which version they're on, and whether the plugin loads and its MCP servers respond without errors. The portal is open to the people who [can submit to the directory](/docs/directory/publish#confirm-you-can-submit-to-the-directory).

The **Usage** tab covers a period you choose, up to 90 days, and you can export the figures as CSV. It shows these groups of figures:

* **Reach**: installs, active accounts, and retention, with installs broken out by surface and by where the install came from, such as the **Discover** tab
* **Versions**: the share of accounts on each version
* **Components**: how often each skill, command, agent, hook, and MCP server is used
* **Quality**: load errors by Claude Code version, and tool calls, error rate, and latency for each MCP server
* **Directory funnel**: listing views, install clicks, and installs

Figures are computed once a day in UTC, and the tab shows the date the data runs through. Until usage is recorded for your plugin, the tab is marked **Preview** and shows sample numbers.

For a connector, [Manage your directory listing](/docs/connectors/building/managing-your-listing#server-health-and-usage-metrics) covers the health badge and usage metrics.

## Directory listing URLs are permanent

Your directory slug is fixed after publication. It determines your connector's permanent listing URL:

```text
https://claude.ai/directory/connectors/SLUG
```

Link to the listing URL from your own documentation or from a **Connect to Claude** button to send users directly to your listing. You can change the display name in the developer portal, but you can't change the slug.
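
Because the slug never changes, you can store it once and build every link from it. This is a minimal sketch that renders the button as a plain HTML link. The helper names and the `example-connector` slug are hypothetical.

```python
from html import escape
from urllib.parse import quote

LISTING_BASE = "https://claude.ai/directory/connectors/"


def listing_url(slug: str) -> str:
    """Hypothetical helper: build the permanent listing URL for a slug."""
    # Percent-encode the slug so it always stays a single path segment.
    return LISTING_BASE + quote(slug, safe="")


def connect_link(slug: str) -> str:
    """Hypothetical helper: render an HTML link that you can style as a button."""
    return f'<a href="{escape(listing_url(slug))}">Connect to Claude</a>'


# Hypothetical slug; replace it with your own.
print(connect_link("example-connector"))
# <a href="https://claude.ai/directory/connectors/example-connector">Connect to Claude</a>
```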

## Delist a connector or plugin

You delist a plugin from the developer portal and a connector by email:

* **To remove a plugin listing:** open the plugin in the developer portal and select **Delist plugin** from the plugin's menu or its **Settings** tab
* **To bring a plugin listing back:** select **Relist plugin** on the **Settings** tab, which asks the directory to restore the listing
* **To remove a connector from the directory:** email `mcp-review@anthropic.com`

## Next steps

* [Manage your directory listing](/docs/connectors/building/managing-your-listing): for a connector, check submission status, review health and usage metrics, and edit the listing
* [Connector verification](/docs/connectors/verification#list-your-own-connector): see how a listing becomes Verified and what each label means to people installing it