# Authentication for connectors
Source: https://claude.com/docs/connectors/building/authentication

Meet Claude's OAuth requirements for remote MCP servers: supported authentication types, client registration, discovery, callback URLs, and token refresh.

A remote MCP server can grant Claude access in one of three ways:

* **OAuth 2.0**: each user signs in to your service with their own account when they connect
* **A static credential**: Claude sends an API key or bearer token in a request header on every call. On a custom connector, the person who adds the connector enters it once
* **No authentication**: the server accepts requests from anyone who has its URL

This page is for developers building a remote MCP server that people use in Claude. The same authentication infrastructure backs claude.ai, Claude Desktop, Claude mobile, Claude Code, and Cowork, so the requirements here apply to all of them.

If you already know MCP authorization, these are the places where Claude's OAuth client is stricter or more specific than the specification:

* A `401` is required to start sign-in, and Claude ignores a `WWW-Authenticate` header on a `200` response, as [Serve discovery metadata](#serve-discovery-metadata) describes
* Claude uses only the first entry in your metadata's `authorization_servers` list, as [Serve discovery metadata](#serve-discovery-metadata) describes
* Claude normally uses a Client ID Metadata Document (CIMD) only when your authorization server metadata advertises both values listed in [DCR and CIMD details](#dcr-and-cimd-details), and otherwise falls back to Dynamic Client Registration (DCR)
* Claude Code's loopback redirect needs a port-agnostic match for `localhost` as well as `127.0.0.1`, as [Callback URLs](#callback-urls) describes
* Claude waits 10 seconds for your discovery, registration, and token endpoints to respond, and 30 seconds for refresh requests, as [Endpoint latency](#endpoint-latency) describes
* A machine-to-machine `client_credentials` grant isn't supported, and [Anthropic-held client credentials](#anthropic-held-client-credentials) are the consent-gated alternative

> [!NOTE]
>
> These cases are covered on other pages:
>
> * **Offering some tools without the user's account**: see [Lazy authentication](/docs/connectors/building/lazy-authentication) to let people use those right away and sign in only when Claude reaches a tool that needs their account
> * **Connecting an organization's users without a consent screen (auto-connect)**: see [Enterprise Managed Auth](/docs/connectors/building/enterprise-managed-auth)
> * **Letting people sign up with their Claude account while they connect**: see [Add Claude as a sign-in option](/docs/connectors/building/sign-in-with-claude)

Use this page to [pick an authentication type](#supported-authentication-types), [register Claude as an OAuth client](#register-claude-as-an-oauth-client), [make discovery and redirects work](#oauth-discovery-and-redirect-uris), and [meet the token endpoint requirements](#token-endpoint-requirements).

## Supported authentication types

Claude supports the following authentication types for remote MCP servers.

| Type | Description | Availability |
| - | - | - |
| `oauth_dcr` | OAuth 2.0 with Dynamic Client Registration ([RFC 7591](https://www.rfc-editor.org/rfc/rfc7591)) | Supported by default |
| `oauth_cimd` | OAuth 2.0 with [Client ID Metadata Document](https://modelcontextprotocol.io/specification/2025-11-25/basic/authorization#client-id-metadata-documents) | Supported by default |
| `oauth_anthropic_creds` | OAuth 2.0 with [Anthropic-held client credentials](#anthropic-held-client-credentials) | Supported. [Enter the client in the developer portal](#enter-your-oauth-client-in-the-developer-portal) |
| `custom_connection` | Custom URL or OAuth client credentials [entered at connection time](#credentials-entered-at-connection-time) | Contact `mcp-review@anthropic.com` |
| `static_headers` | Fixed credential (API key or bearer token) sent as a request header. On a custom connector, the person adding the connector enters it | Custom connectors on Free, Pro, Max, Ultra, Team, and Enterprise plans |
| `none` | No authentication (authless server) | Supported by default. To leave some tools open and require sign-in for others, see [Lazy authentication](/docs/connectors/building/lazy-authentication) |

If your server URL varies per customer, read [Servers with per-customer URLs](#servers-with-per-customer-urls) before you pick a type.

### Static credentials in request headers

With a static credential, Claude sends an API key or bearer token in a request header on every call. Custom connectors can use it on Free, Pro, Max, Ultra, Team, and Enterprise plans, and the person who adds the connector enters the credential once. On Team and Enterprise plans, an Owner adds the connector and enters the credential for everyone in the organization. If your server accepts a static credential:

* **Read the credential from a request header**: standard authentication header names such as `authorization`, `x-api-key`, and `x-auth-token` work for every connector. If you need a different header name, Anthropic has to approve it, so ask `mcp-review@anthropic.com` first
* **Never accept it in the URL**: don't read tokens from query parameters such as `?token=` or `?apiKey=`. URLs end up in server logs, proxies, and browser history, and the MCP authorization specification [prohibits access tokens in the query string](https://modelcontextprotocol.io/specification/2025-11-25/basic/authorization#token-requirements)
* **Don't use it to identify the user**: on Team and Enterprise plans, every member's requests carry the same key. If your tools need to act as the individual user, use OAuth instead
* **Tell the people who add your connector what to enter**: document the header name and where they get the key. [Authenticate with request headers](/docs/connectors/custom/add-unlisted#authenticate-with-request-headers) shows what they see when adding the connector
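
The first two rules can be sketched as a framework-neutral check. The function name, the choice of `x-api-key`, the list of rejected query parameters, and the status codes are assumptions for illustration, not requirements from Claude.

```python
import hmac
from urllib.parse import parse_qs, urlsplit

# Assumption: this server documents x-api-key as its header name.
CREDENTIAL_HEADER = "x-api-key"
# Assumption: illustrative list of query parameter names to refuse (lowercase).
FORBIDDEN_QUERY_KEYS = {"token", "apikey", "access_token"}


def check_static_credential(url: str, headers: dict, expected: str) -> int:
    """Hypothetical helper: return the HTTP status for a request."""
    # Refuse credentials in the URL, even when the header is also valid.
    query = parse_qs(urlsplit(url).query, keep_blank_values=True)
    if {key.lower() for key in query} & FORBIDDEN_QUERY_KEYS:
        return 400

    # HTTP header names are case-insensitive.
    normalized = {name.lower(): value for name, value in headers.items()}
    supplied = normalized.get(CREDENTIAL_HEADER, "")

    # compare_digest avoids leaking how much of the key matched through timing.
    if not supplied or not hmac.compare_digest(supplied.encode(), expected.encode()):
        return 401
    return 200
```

The check returns only a status and no user identity, because the same key can arrive from every member of an organization.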

### Servers with per-customer URLs

The submission portal's **Connection** step asks how users reach your server, and you pick one of these options:

* **Universal URL**: every user connects to the same URL
* **Multiple URLs**: you list a fixed set of labeled URLs, such as one per region, and users pick one when they connect
* **URL pattern**: you give an anchored regular expression that every customer's URL must match, such as `^https://[a-z0-9-]+\.mcp\.example\.com/mcp$`. Each user enters their own URL when they connect, and Claude accepts it only if it matches. Keep the host part of the pattern lowercase, because Claude lowercases the host of the URL the user enters before checking it
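
To try a URL pattern before you submit it, you can approximate the check locally. This sketch lowercases the host of the URL and then matches it against the pattern. The `accepts` helper is hypothetical.

```python
import re
from urllib.parse import urlsplit

# The example pattern from the URL pattern option.
URL_PATTERN = re.compile(r"^https://[a-z0-9-]+\.mcp\.example\.com/mcp$")


def accepts(url: str) -> bool:
    """Hypothetical helper: approximate the URL pattern check."""
    parts = urlsplit(url)
    # Lowercase the host before checking the pattern.
    normalized = url.replace(parts.netloc, parts.netloc.lower(), 1)
    return URL_PATTERN.fullmatch(normalized) is not None


print(accepts("https://Acme.MCP.example.com/mcp"))            # True
print(accepts("https://acme.mcp.example.com.evil.test/mcp"))  # False
```

The second URL fails because the pattern requires `/mcp` right after `example.com`, so a lookalike host with a longer suffix can't match.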

You can choose any option under **Users connect to different URLs**, such as **Multiple URLs** or a **URL pattern**, in a new submission. A listing that uses one can be published only once it has the **Verified** label, and its review takes longer.

You choose the URL option and the authentication type separately, but the URL option limits which authentication types work, as the following table shows. For request headers (`static_headers`) on a listing, including one with a URL pattern, see [Which credentials Claude uses when several are set](#which-credentials-claude-uses-when-several-are-set).

| Type | Universal URL | Multiple URLs | URL pattern |
| - | - | - | - |
| `oauth_dcr` | Yes | Yes | Yes |
| `oauth_cimd` | Yes | Yes | Yes |
| `oauth_anthropic_creds` | Yes | Yes | No |
| `custom_connection` | Yes | No | Yes |
| `none` | Yes | Yes | Yes |

For a URL pattern, use these authentication types in order of preference:

1. Client ID Metadata Document (CIMD). Every customer's authorization server must advertise both CIMD values listed in [DCR and CIMD details](#dcr-and-cimd-details).
2. [Dynamic Client Registration](#dcr-and-cimd-details) (DCR). Every customer's authorization server must expose a `registration_endpoint`.
3. [Credentials entered at connection time](#credentials-entered-at-connection-time), if your customers' authorization servers support neither. Each customer then has to create an OAuth client for Claude themselves.

## Register Claude as an OAuth client

For the OAuth types, Claude needs a client identity at your authorization server. Claude can register itself through DCR or identify itself with a CIMD, Anthropic can hold a client you create, or each customer can enter their own client when they connect.

### DCR and CIMD details

If your authorization server doesn't support DCR, meaning it exposes no `registration_endpoint`, you have these options:

* Expose a `registration_endpoint`
* Support CIMD instead. Claude normally selects CIMD only when your authorization server metadata advertises both `"client_id_metadata_document_supported": true` and `"none"` in `token_endpoint_auth_methods_supported`, and otherwise falls back to DCR. The `"none"` value is required because Claude's CIMD client then authenticates as a public client at your token endpoint. If your metadata lists `private_key_jwt`, Claude can instead present a second metadata document, whose URL ends in `/confidential_client`, and authenticate with a signed client assertion. On [Enterprise Managed Auth](/docs/connectors/building/enterprise-managed-auth) exchanges, Claude can do this even when `"none"` isn't listed. On other sign-ins, it can do this only for some servers. See [lazy authentication](/docs/connectors/building/lazy-authentication#identify-claude-with-a-client-id-metadata-document) for a worked CIMD example
* Switch to `oauth_anthropic_creds`, if your listing doesn't use a URL pattern

If your server URL varies per customer and DCR isn't available, CIMD is the recommended path. Every customer's authorization server must advertise both CIMD values. Otherwise Claude normally falls back to DCR for that customer, which needs a `registration_endpoint`.
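
A small check like the following can predict which path each customer's authorization server metadata leads to. It's a sketch of the normal selection rule only and ignores the `private_key_jwt` case. The function name, return labels, and sample metadata are assumptions.

```python
def expected_registration(metadata: dict) -> str:
    """Hypothetical helper: return 'cimd', 'dcr', or 'unavailable'."""
    cimd = metadata.get("client_id_metadata_document_supported") is True
    public = "none" in metadata.get("token_endpoint_auth_methods_supported", [])
    if cimd and public:
        return "cimd"  # both CIMD values are advertised
    if metadata.get("registration_endpoint"):
        return "dcr"  # fallback, which needs a registration_endpoint
    return "unavailable"


# Assumption: sample metadata for two made-up customers.
customers = {
    "acme": {
        "client_id_metadata_document_supported": True,
        "token_endpoint_auth_methods_supported": ["none"],
    },
    "globex": {
        "client_id_metadata_document_supported": True,
        "token_endpoint_auth_methods_supported": ["client_secret_basic"],
    },
}

for name, metadata in customers.items():
    print(name, expected_registration(metadata))
# acme cimd
# globex unavailable
```

The second customer advertises only one of the two CIMD values and has no `registration_endpoint`, so neither path is open.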

If you expect high traffic from the directory, prefer CIMD or `oauth_anthropic_creds` over DCR. With DCR, Claude registers a new client on every fresh connection, which can leave a very large number of registered clients on your authorization server. CIMD and Anthropic-held credentials avoid the registration call entirely.

### Anthropic-held client credentials

With `oauth_anthropic_creds`, you create an OAuth client for Claude in your authorization server and enter its client ID and secret in the developer portal. Anthropic uses the credentials only for token exchange on behalf of consenting users. Users still go through your standard OAuth consent screen when they connect. A machine-to-machine `client_credentials` grant, where a token is issued with no user, isn't supported.

A listing can use Anthropic-held client credentials whether it's labeled **Community** or **Verified**. The credentials are tied to exact server URLs, so they can't be used with a [URL pattern](#servers-with-per-customer-urls), where each customer enters their own URL.

Before you enter the client in the portal:

* **Create a confidential client**: create a client ID and secret for Claude in your authorization server, and register the redirect URI `https://claude.ai/api/mcp/auth_callback`
* **Plan for Claude Code separately**: claude.ai on the web, Desktop, mobile, and Cowork share this client. Claude Code doesn't use it, and instead uses its own Client ID Metadata Document and a loopback redirect, as [Callback URLs](#callback-urls) describes

### Enter your OAuth client in the developer portal

If your listing uses Anthropic-held client credentials, enter your OAuth client in the **How users authenticate** section when you [submit your connector](/docs/connectors/building/submission):

1. Under **Authentication requirement**, select **Always required** or **Required when the server asks**.
2. Under **Authentication methods**, find the **OAuth sign-in** card. If there's none, click **Add OAuth sign-in**.
3. Under **OAuth client**, select **Anthropic-held client credentials** and enter your client ID in the **Client ID** field.
4. Under **Client secret**, select **Anthropic holds a client secret** and enter the secret.

When you submit, the portal stores the secret and doesn't show it again. If you reload the page before you submit, enter the secret again. Once your listing is published, Claude uses the client for new connections, except in the cases that [Which credentials Claude uses when several are set](#which-credentials-claude-uses-when-several-are-set) describes.

To change the client later, open your listing's submission detail page in the [developer portal](https://claude.ai/directory/manage), go to **Connection & authentication**, and click **Edit authentication** or **Author authentication**, whichever the section shows. On a published listing:

* **A new client ID waits for a reviewer**: keep your old client working on your authorization server, because people who connected earlier signed in with it
* **Switching from another sign-in method needs Anthropic**: email `directory@anthropic.com` with your listing's name and its exact server URLs, then save the change once Anthropic confirms. Don't put the secret in the email

### Which credentials Claude uses when several are set

For a directory listing where Anthropic holds your client secret, the OAuth client that Claude uses to sign users in can come from one of three places:

* **The user's organization**: a client that an admin in the user's organization entered for your server's URL, such as when adding your server as a custom connector
* **You**: the client you entered in the developer portal
* **Anthropic**: a client that Anthropic set up for your server's URL

For new connections, Claude checks them in that order and uses the first one it finds. If the organization's or Anthropic's client has a different client ID from your listing's, sign-in fails instead of moving on to the next one.
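
One way to read that order is as a first-match lookup that stops on a mismatch. The sketch below is a mental model rather than Claude's code, and the names are hypothetical.

```python
from typing import Optional


class SignInError(Exception):
    """Hypothetical error for a sign-in that can't continue."""


def resolve_client(
    listing_client_id: str,
    organization: Optional[str],
    portal: Optional[str],
    anthropic: Optional[str],
) -> Optional[str]:
    """Hypothetical helper: return which source supplies the client, if any."""
    sources = (
        ("organization", organization),
        ("portal", portal),
        ("anthropic", anthropic),
    )
    for source, client_id in sources:
        if client_id is None:
            continue  # nothing set here, so check the next source
        # A different client ID fails sign-in instead of moving on to the next source.
        if source != "portal" and client_id != listing_client_id:
            raise SignInError(f"{source} client ID differs from the listing's")
        return source
    return None
```

In this model, an organization client with a different ID blocks sign-in even though a valid portal client is next in line.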

These cases change which client is used, or whether you can save yours:

* **Some connections, such as older ones**: these don't use the client you entered. They use the organization's or Anthropic's client if either exists, and otherwise your server's own [DCR or CIMD](#dcr-and-cimd-details) registration. If there's no such client and your server supports neither, sign-in fails for those connections
* **A client Anthropic already holds**: if Anthropic holds a client for any of your listing's URLs, you can't save your client secret or request header values on a published listing. You can save them once Anthropic removes its client or checks your listing again. On a listing that isn't published yet, you can save them, but the listing can't go live until Anthropic checks it. In either case, email `directory@anthropic.com` with your listing's name and its exact server URLs, and don't put the secret in the email
* **Custom connectors**: a custom connector that someone adds with your server's URL never uses the client secret you entered in the portal
* **Enterprise Managed Auth sign-ins**: these don't use the client you entered in the developer portal. For how to register Claude for those sign-ins, see [Enterprise Managed Auth prerequisites](/docs/connectors/building/enterprise-managed-auth#prerequisites)

For each request header on your listing, you choose who supplies the value. Select the **Anthropic holds one shared value** checkbox in the developer portal to enter one value that every organization uses, or leave it unchecked to have each person who adds your connector enter their own value. You can't select the checkbox on a listing with a [URL pattern](#servers-with-per-customer-urls). Header values come only from you or from the people who add your connector, never from Anthropic.

### Credentials entered at connection time

`custom_connection` asks each customer for the OAuth client that Claude should use, instead of Claude registering one or Anthropic holding one.

Each customer must be able to create an OAuth client in your product, which usually means an administrator sets up the connector for their organization. If your customers can't create OAuth clients, use CIMD or DCR instead.

When a user adds your connector, Claude shows a form with these fields:

* **Server URL**, if your listing uses a URL pattern. Claude accepts the URL only if it matches the pattern
* **OAuth client ID** and **OAuth client secret**. You choose which of the two to ask for, and whether each is required or optional

The form links to pages you supply: one for where the customer finds their server URL, and one for how they get the credentials. The credentials page must explain how a customer creates an OAuth client for Claude in your product and registers the redirect URI `https://claude.ai/api/mcp/auth_callback`.

If a user leaves an optional client secret blank, Claude uses the client ID as a public client. If a user leaves an optional client ID blank, Claude falls back to its standard order: Anthropic-held credentials for that URL if Anthropic holds any, then CIMD, then DCR. See [DCR and CIMD details](#dcr-and-cimd-details).
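
Written as a decision function, the blank-field behavior looks roughly like this. The function, its parameters, and its return labels are hypothetical, and treating an ID plus a secret as a confidential client is an assumption.

```python
def client_for_connection(
    client_id: str,
    client_secret: str,
    anthropic_holds_credentials: bool,
    cimd_advertised: bool,
    dcr_available: bool,
) -> str:
    """Hypothetical helper: label the client used for a submitted form."""
    if client_id:
        # Assumption: an ID with a secret acts as a confidential client.
        # An ID without a secret is used as a public client.
        return "entered_confidential" if client_secret else "entered_public"

    # Blank client ID: follow the standard order.
    if anthropic_holds_credentials:
        return "anthropic_held"
    if cimd_advertised:
        return "cimd"
    if dcr_available:
        return "dcr"
    return "unavailable"
```

The last branch suggests making the client ID required when your customers' authorization servers support neither CIMD nor DCR.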

If you later stop asking for credentials, connections already made with user-entered credentials keep using them, and an organization keeps the form until no one in it still has the connector.

To use this flow, email `mcp-review@anthropic.com` with which fields you need, whether each is required, and the page each one should link to.

### PKCE and requested scopes

Claude includes a [PKCE](https://datatracker.ietf.org/doc/html/rfc7636) `code_challenge` with `code_challenge_method=S256` on every authorization request, regardless of which registration mechanism it uses. Your authorization server must support S256 PKCE. The [MCP authorization spec](https://modelcontextprotocol.io/specification/2025-11-25/basic/authorization#authorization-code-protection) also requires it to advertise `"code_challenge_methods_supported": ["S256"]` in its metadata so spec-compliant clients can verify support before starting the flow.
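
On your side, S256 support means storing the challenge from the authorization request and checking it against the `code_verifier` at the token endpoint. This is a minimal sketch of that check. The function names are hypothetical, and it assumes you saved the challenge and method alongside the authorization code.

```python
import base64
import hashlib
import hmac
import re

# RFC 7636: a verifier is 43 to 128 unreserved characters.
VERIFIER_FORMAT = re.compile(r"[A-Za-z0-9._~-]{43,128}")


def s256_challenge(verifier: str) -> str:
    """Return base64url(SHA-256(verifier)) without padding."""
    digest = hashlib.sha256(verifier.encode("ascii")).digest()
    return base64.urlsafe_b64encode(digest).rstrip(b"=").decode("ascii")


def verify_pkce(stored_challenge: str, stored_method: str, verifier: str) -> bool:
    """Hypothetical helper: check a verifier during the code exchange."""
    # Assumption: this server accepts S256 only.
    if stored_method != "S256" or not VERIFIER_FORMAT.fullmatch(verifier):
        return False
    expected = s256_challenge(verifier)
    return hmac.compare_digest(expected.encode(), stored_challenge.encode())
```

RFC 7636 specifies an `invalid_grant` error when the verifier doesn't match the stored challenge.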

To control which scopes Claude requests, include a `scope` parameter in the `WWW-Authenticate` header on your `401` response. If you don't, Claude requests the scopes your protected resource metadata advertises in `scopes_supported`. Claude also appends `offline_access` when your authorization server metadata lists it in `scopes_supported`, to obtain a refresh token. See [lazy authentication](/docs/connectors/building/lazy-authentication#answer-a-protected-call-with-401-before-the-mcp-sdk-runs) for the canonical `401` shape.
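
The sketch below builds a challenge header with a `scope` parameter and models which scopes Claude would then request. Both functions are hypothetical, and the scope names and URL are placeholders.

```python
def bearer_challenge(resource_metadata_url: str, scopes: list) -> str:
    """Hypothetical helper: build the WWW-Authenticate value for a 401."""
    value = f'Bearer resource_metadata="{resource_metadata_url}"'
    if scopes:
        joined = " ".join(scopes)  # OAuth scopes are space-delimited
        value += f', scope="{joined}"'
    return value


def requested_scopes(challenge_scopes: list, resource_meta: dict, auth_meta: dict) -> list:
    """Hypothetical model of the scopes in the authorization request."""
    # Scopes on the 401 win. Otherwise use the protected resource metadata.
    scopes = list(challenge_scopes or resource_meta.get("scopes_supported", []))
    # offline_access depends on the authorization server metadata.
    offered = auth_meta.get("scopes_supported", [])
    if "offline_access" in offered and "offline_access" not in scopes:
        scopes.append("offline_access")
    return scopes


# Assumption: files:read and files:write are placeholder scope names.
resource_meta = {"scopes_supported": ["files:read", "files:write"]}
auth_meta = {"scopes_supported": ["files:read", "offline_access"]}
print(requested_scopes(["files:read"], resource_meta, auth_meta))
# ['files:read', 'offline_access']
```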

## OAuth discovery and redirect URIs

Claude finds your authorization server by reading your protected resource metadata, then sends the user back to a redirect URI that depends on which Claude surface they're using. Both steps have requirements your server and authorization server must meet.

### Serve discovery metadata

Claude locates your authorization server through your [protected resource metadata](https://www.rfc-editor.org/rfc/rfc9728) document, and the authorization server it names can be on a different host from your MCP server. For Claude to find and use that document:

* **Return `401` with a `resource_metadata` pointer**: answer unauthenticated requests with a `401` whose `WWW-Authenticate` header points at the document
* **Make `resource` match your MCP server URL exactly**: the document's `resource` field must equal the URL as the user enters it in Claude, including any path component
* **List your primary issuer first**: the document's `authorization_servers` field must list your authorization server's issuer URL. If you list more than one, Claude uses the first entry and doesn't fall back to later entries
* **Serve authorization server metadata Claude can reach**: your authorization server must serve its own discovery metadata, either [RFC 8414](https://www.rfc-editor.org/rfc/rfc8414) authorization server metadata or [OpenID Connect Discovery 1.0](https://openid.net/specs/openid-connect-discovery-1_0.html), at its `/.well-known/` paths. That host must also be reachable from Anthropic's [published egress range](https://platform.claude.com/docs/en/api/ip-addresses). Discovery requests to the authorization server come from the same IP range as requests to your MCP server, so a WAF in front of your identity provider can break the flow even when your MCP server is reachable
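
A minimal protected resource metadata document, with a self-check for the `resource` and `authorization_servers` rules, might look like this. The URLs, the scope name, and the `metadata_problems` helper are assumptions for illustration.

```python
import json

# Assumption: placeholder URLs and scope name.
PROTECTED_RESOURCE_METADATA = {
    "resource": "https://mcp.example.com/mcp",  # includes the path component
    "authorization_servers": ["https://auth.example.com"],  # primary issuer first
    "scopes_supported": ["files:read"],
}


def metadata_problems(document: dict, entered_url: str, primary_issuer: str) -> list:
    """Hypothetical helper: list rule violations in the document."""
    problems = []
    # Exact string comparison, so a trailing slash counts as a difference.
    if document.get("resource") != entered_url:
        problems.append("resource doesn't match the URL users enter")
    # Only the first entry is used.
    if document.get("authorization_servers", [])[:1] != [primary_issuer]:
        problems.append("primary issuer isn't listed first")
    return problems


# The JSON body to serve at the resource_metadata URL.
print(json.dumps(PROTECTED_RESOURCE_METADATA, indent=2))
```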

The `401` response carries the pointer in its `WWW-Authenticate` header. This is the same handshake described in [Answer a protected call with 401 before the MCP SDK runs](/docs/connectors/building/lazy-authentication#answer-a-protected-call-with-401-before-the-mcp-sdk-runs):

```http
HTTP/1.1 401 Unauthorized
WWW-Authenticate: Bearer resource_metadata="https://mcp.example.com/.well-known/oauth-protected-resource"
```

The `401` status is required, because Claude doesn't honor a `WWW-Authenticate` header on a `200` response. The `resource_metadata` URL doesn't have to be on the MCP server's origin. It can be any HTTPS location that serves the JSON document, which makes this the most reliable path on serverless or edge platforms that only route requests under a path prefix and can't serve `/.well-known/*` at the root.

If your `401` doesn't include a `resource_metadata` pointer, Claude can still infer the metadata location by probing your MCP server's origin: `/.well-known/oauth-protected-resource/<your-mcp-path>` first, then `/.well-known/oauth-protected-resource`. Treat this as a fallback, because it works only when your platform serves `/.well-known/*` paths.
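
To see which URLs that fallback would try for your server, you can derive them from the MCP URL. The helper below is hypothetical.

```python
from urllib.parse import urlsplit


def fallback_metadata_urls(mcp_url: str) -> list:
    """Hypothetical helper: list the well-known URLs in probe order."""
    parts = urlsplit(mcp_url)
    root = f"{parts.scheme}://{parts.netloc}/.well-known/oauth-protected-resource"
    # The path-suffixed form comes first when the MCP URL has a path.
    path = parts.path.lstrip("/")
    return [f"{root}/{path}", root] if path else [root]


for url in fallback_metadata_urls("https://mcp.example.com/mcp"):
    print(url)
# https://mcp.example.com/.well-known/oauth-protected-resource/mcp
# https://mcp.example.com/.well-known/oauth-protected-resource
```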

> [!NOTE]
>
> If your authorization server is Microsoft Entra ID, you must also register the MCP server URL as an Application ID URI on your Entra app registration, or the token request fails with `AADSTS9010010`. See [Microsoft Entra ID rejects the resource value](/docs/connectors/building/troubleshooting#microsoft-entra-id-rejects-the-resource-value) for the steps.

If you control both hosts, you can instead serve the MCP endpoint and the authorization server behind a single custom domain that routes both `/.well-known/*` and your MCP path.

> [!TIP]
>
> A common symptom of a discovery failure is that your MCP server receives the initial request but your authorization server sees no traffic at all. That happens when neither discovery method works: there's no `WWW-Authenticate: Bearer resource_metadata=…` header on your `401`, and the well-known paths on your MCP server's origin return `404`. With no metadata to read, Claude never learns where your authorization server is, and the connection fails with "Couldn't reach the MCP server." See [troubleshooting](/docs/connectors/building/troubleshooting) for the full diagnostic flow.

### Callback URLs

The redirect URI Claude sends depends on which surface the user connects from: the hosted Claude apps use one fixed callback URL and Claude Code uses a loopback redirect. Your authorization server must accept both.

For the hosted Claude apps, which are claude.ai on the web, Desktop, mobile, and Cowork, register exactly this redirect URI:

```text
https://claude.ai/api/mcp/auth_callback
```

For Claude Code, accept a loopback redirect on any port. Claude Code is a native client and uses an [RFC 8252](https://datatracker.ietf.org/doc/html/rfc8252) loopback redirect on an ephemeral port that varies per session, such as:

```text
http://localhost:3118/callback
```

Claude Code declares `http://localhost/callback` and `http://127.0.0.1/callback` in its [Client ID Metadata Document](https://claude.ai/oauth/claude-code-client-metadata), so match both with the port component ignored. [RFC 8252 section 7.3](https://datatracker.ietf.org/doc/html/rfc8252#section-7.3) requires this for the IP-literal form (`127.0.0.1`). Apply the same port-agnostic match to `localhost` so Claude Code works, even though RFC 8252 section 8.3 discourages `localhost`. See [lazy authentication](/docs/connectors/building/lazy-authentication#match-loopback-redirect-uris-without-the-port) for implementation details.
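
One way to accept both kinds of redirect is to compare exactly by default and ignore the port only for loopback hosts. The `redirect_matches` helper is a hypothetical sketch, and rejecting userinfo and malformed ports is an added precaution rather than a requirement from Claude.

```python
from urllib.parse import urlsplit

LOOPBACK_HOSTS = {"localhost", "127.0.0.1"}


def redirect_matches(registered: str, requested: str) -> bool:
    """Hypothetical helper: match a requested redirect URI to a registered one."""
    if requested == registered:
        return True  # exact match, such as the hosted Claude callback URL

    reg, req = urlsplit(registered), urlsplit(requested)
    # Only http loopback registrations get the port-agnostic match.
    if reg.scheme != "http" or reg.hostname not in LOOPBACK_HOSTS:
        return False
    # Added precaution: refuse userinfo in the authority.
    if "@" in req.netloc:
        return False
    try:
        req.port  # raises ValueError when the port is malformed
    except ValueError:
        return False
    # Compare every remaining component except the port.
    return (req.scheme, req.hostname, req.path, req.query, req.fragment) == (
        reg.scheme, reg.hostname, reg.path, reg.query, reg.fragment
    )


print(redirect_matches("http://localhost/callback", "http://localhost:3118/callback"))  # True
```

The host still has to match, so `localhost` and `127.0.0.1` are each checked against their own registered URI.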

On your consent screen, display the redirect URI's hostname clearly. The [MCP authorization spec](https://modelcontextprotocol.io/specification/2025-11-25/basic/authorization#localhost-redirect-uri-risks) requires this and recommends an extra warning when the only registered redirect URIs are loopback addresses, because any local process can bind a port and claim to be the client.
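
The two values a consent screen needs can be computed from the client's redirect URIs. This sketch uses a hypothetical `consent_details` helper and assumes three hostnames cover the loopback cases you care about.

```python
from urllib.parse import urlsplit

# Assumption: these hostnames count as loopback for the warning.
LOOPBACK_HOSTS = {"localhost", "127.0.0.1", "::1"}


def consent_details(requested: str, registered: list) -> dict:
    """Hypothetical helper: values to render on the consent screen."""
    hosts = [urlsplit(uri).hostname for uri in registered]
    return {
        # Always show where the user is about to be sent.
        "redirect_host": urlsplit(requested).hostname,
        # Warn when every registered redirect URI is a loopback address.
        "loopback_warning": bool(hosts) and all(h in LOOPBACK_HOSTS for h in hosts),
    }
```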

## Token endpoint requirements

Your token endpoint handles Claude's initial code exchange and every later refresh, and Claude enforces response-time limits on it and on your other OAuth endpoints.

### Token refresh

Claude refreshes tokens reactively on a `401` response, and proactively up to five minutes before the stored expiry. To avoid refresh failures:

* Return the RFC 6749 error code `invalid_grant` when a refresh token is no longer valid, not `invalid_request` or a custom code
* Rotate refresh tokens for public-client connections. DCR registers Claude as a public client, and CIMD normally does too. The [MCP authorization spec](https://modelcontextprotocol.io/specification/2025-11-25/basic/authorization#token-theft) adopts OAuth 2.1's requirement to rotate or sender-constrain refresh tokens for public clients. If you rotate, return the new refresh token in the same response that invalidates the old one
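
Both points can be sketched with an in-memory store. The class, its methods, and the one-hour access token lifetime are assumptions, and a real server would persist tokens, expire them, and make the swap atomic.

```python
import secrets


class RefreshStore:
    """Hypothetical single-process store that rotates refresh tokens."""

    def __init__(self) -> None:
        self._grants = {}  # refresh token -> (client_id, user)

    def issue(self, client_id: str, user: str) -> str:
        token = secrets.token_urlsafe(32)
        self._grants[token] = (client_id, user)
        return token

    def refresh(self, client_id: str, token: str) -> tuple:
        """Return (HTTP status, JSON body) for a refresh request."""
        grant = self._grants.get(token)
        # Unknown, already rotated, or issued to another client.
        if grant is None or grant[0] != client_id:
            return 400, {"error": "invalid_grant"}

        del self._grants[token]  # invalidate the old token
        return 200, {
            "access_token": secrets.token_urlsafe(32),
            "token_type": "Bearer",
            "expires_in": 3600,  # assumption: one-hour lifetime
            # The replacement travels in the same response.
            "refresh_token": self.issue(*grant),
        }
```

Because Claude can refresh up to five minutes before expiry, an access token lifetime well above five minutes likely avoids near-constant refreshes.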

Your `/token` endpoint must accept `Content-Type: application/x-www-form-urlencoded` per [RFC 6749 section 4.1.3](https://www.rfc-editor.org/rfc/rfc6749#section-4.1.3). Claude sends both the initial token exchange and refresh requests with this content type. Some web frameworks default to JSON-only body parsing, so if your endpoint returns `415 Unsupported Media Type`, register a form-urlencoded body parser. Dynamic client registration at `/register` uses `application/json` per [RFC 7591 section 3.1](https://www.rfc-editor.org/rfc/rfc7591#section-3.1), so don't assume the same parser works for both.
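
A framework-neutral sketch of per-endpoint parsing follows. The `parse_body` function and the exception are hypothetical, and it assumes UTF-8 bodies and endpoints mounted at exactly `/token` and `/register`.

```python
import json
from urllib.parse import parse_qsl

FORM = "application/x-www-form-urlencoded"
# Assumption: the endpoints are mounted at these exact paths.
EXPECTED_TYPES = {"/token": FORM, "/register": "application/json"}


class UnsupportedMediaType(Exception):
    """Hypothetical error that the caller maps to a 415 response."""


def parse_body(path: str, content_type: str, body: bytes) -> dict:
    """Hypothetical helper: pick the parser each endpoint needs."""
    # Drop parameters such as "; charset=UTF-8" before comparing.
    media_type = content_type.split(";")[0].strip().lower()
    if media_type != EXPECTED_TYPES[path]:
        raise UnsupportedMediaType(media_type)
    if media_type == FORM:
        return dict(parse_qsl(body.decode("utf-8")))
    return json.loads(body)


print(parse_body("/token", FORM, b"grant_type=refresh_token&refresh_token=abc"))
# {'grant_type': 'refresh_token', 'refresh_token': 'abc'}
```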

### Endpoint latency

Claude waits up to 10 seconds for a response from your OAuth discovery, registration, and token endpoints, and up to 30 seconds for refresh token requests. If no response arrives within that window, Claude treats the flow as a failure, even if your server eventually completes the request. Aim well under these limits. A token endpoint that takes several seconds to respond produces intermittent connection failures for users.

If your token endpoint depends on slow downstream calls, send the HTTP response headers and body as soon as they're ready instead of buffering them behind other work, and check that no reverse proxy, API gateway, or WAF in front of the endpoint is holding the response.
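
To keep an eye on these limits, you could time each endpoint and grade the result. The limits come from this section. The helper names and the 20% target are assumptions that stand in for "well under".

```python
import time
from typing import Callable

# Seconds Claude waits for each kind of request.
LIMITS = {"discovery": 10.0, "registration": 10.0, "token": 10.0, "refresh": 30.0}
# Assumption: aim for a fifth of the limit to leave headroom.
TARGET_FRACTION = 0.2


def measure(call: Callable[[], object]) -> float:
    """Hypothetical helper: return how many seconds a call takes."""
    start = time.monotonic()
    call()
    return time.monotonic() - start


def grade(kind: str, elapsed: float) -> str:
    """Hypothetical helper: compare a timing with the limit for its kind."""
    limit = LIMITS[kind]
    if elapsed >= limit:
        return "fail"
    if elapsed > limit * TARGET_FRACTION:
        return "slow"
    return "ok"
```

Pass `measure` a call that reads the whole response through your public hostname, such as `lambda: urllib.request.urlopen(url, timeout=30).read()`, so the timing includes any proxy or WAF.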

## Enterprise and custom connector authentication

You don't need a separate OAuth application for each enterprise customer, but a customer's organization can supply its own OAuth client or connect its users without a consent screen.

### Enterprise authentication

Unless your listing asks for credentials at connection time, enterprise customers connect through the same OAuth application as everyone else. Scope what each user can reach with your service's own per-user permissions rather than with a per-tenant OAuth app. These cases work differently:

* **Auto-connect**: an organization can connect its users with an identity assertion signed by its identity provider or by Claude instead of an interactive OAuth consent step. See [Enterprise Managed Auth](/docs/connectors/building/enterprise-managed-auth) for what your authorization server needs to support
* **Customer-supplied OAuth client**: a listing that asks for [credentials entered at connection time](#credentials-entered-at-connection-time) has each customer supply its own OAuth client, and an administrator who adds your server as a [custom connector](#custom-connectors) can enter one too

### Custom connectors

When a customer adds your server by URL as a custom connector, Claude identifies itself to your authorization server in one of three ways: with the Client ID Metadata Document that Anthropic hosts for it, through Dynamic Client Registration, or with an OAuth client ID the customer registered with you and enters in the dialog. [Choose authentication settings](/docs/connectors/custom/add-unlisted#choose-authentication-settings) shows the dialog the customer sees. On your side:

* **Support CIMD or DCR**: customers can then connect without registering a client with you first. See [DCR and CIMD details](#dcr-and-cimd-details) for what each needs from your authorization server
* **Require a client secret only for confidential clients**: the secret is optional in the dialog, so customers need one only if your authorization server requires confidential-client authentication
* **Use request headers for a fixed API key or token**: for servers that authenticate with a fixed credential rather than OAuth, request header authentication (`static_headers`) is available on Free, Pro, Max, Ultra, Team, and Enterprise plans. See [Supported authentication types](#supported-authentication-types) and [Authenticate with request headers](/docs/connectors/custom/add-unlisted#authenticate-with-request-headers) for what customers see when they add your server

## Network reference

If you need to allowlist Anthropic for conditional access or firewall rules, see [Anthropic's list of outbound IP addresses](https://platform.claude.com/docs/en/api/ip-addresses#outbound-ip-addresses).

## Next steps

* [Lazy authentication](/docs/connectors/building/lazy-authentication): let people use the tools that don't need their account right away, and ask them to sign in only when Claude reaches one that does
* [Enterprise Managed Auth](/docs/connectors/building/enterprise-managed-auth): support auto-connect by accepting identity assertions from a customer's identity provider or from Claude instead of an interactive consent step
* [Test your connector](/docs/connectors/building/testing): add your server as a custom connector and exercise the auth flow
* [Troubleshoot your connector](/docs/connectors/building/troubleshooting): diagnose "Couldn't reach the MCP server" and "Authorization with the MCP server failed"