# Directory connectors vs custom connectors
Source: https://claude.com/docs/connectors/building/directory-vs-custom

Compare directory-listed and custom connectors: Anthropic review, in-product discovery, install links, Suggested Connectors, and per-tenant URL listings.

A directory connector is an MCP server listed in Anthropic's directory after review, and a custom connector is one that a user or an organization Owner adds to Claude by entering its URL. Both run on the same MCP infrastructure, with the same transport and authentication. They differ in review, discoverability, distribution, and some features, such as [file transfers](/docs/connectors/building/files).

This page is for developers deciding whether to list a server in the directory, distribute it as a custom connector, or do both. It compares the two, shows the install link each one gets, and covers listing patterns for enterprise and multi-tenant servers.

> [!NOTE]
>
> To see how directory and custom connectors look to a Claude user, including the Verified and Community labels, see [connector verification](/docs/connectors/verification).

## Compare directory and custom connectors

Directory and custom connectors differ in what surrounds the runtime: who reviews the server, how users find it, and which Anthropic-side features it can use.

| Aspect | Directory connector | Custom connector |
| - | - | - |
| **Runtime** | Same | Same, but plan for an MCP App's views to [lose some device features](/docs/connectors/building/mcp-apps/embedded-sites#device-features-in-views-that-embed-sites) |
| **Anthropic review** | Yes | No |
| **In-product discovery** | Browse, search, Suggested Connectors | None |
| **Distribution** | [Directory link](#share-an-install-link) | [Install link](#share-an-install-link) or manual URL entry |
| **Anthropic-held client credentials** | Available | Not available |
| **[External link](/docs/connectors/building/mcp-apps/external-links) confirmation** | Can allowlist destinations to skip the modal | Can't allowlist destinations |
| **[Websites embedded](/docs/connectors/building/mcp-apps/embedded-sites) in an MCP App** | Load only if the listing is Verified and allows their origins | Where available, load only after the user allows them in a conversation |
| **[Entry points](/docs/connectors/building/mcp-apps/entry-points) for an MCP App** | Where available, only under a Verified listing | Where available, no listing needed |
| **[File transfers](/docs/connectors/building/files)** | Where available, for a listing that meets the [requirements](/docs/connectors/building/files#requirements-for-file-transfers) | Not available |
| **Appears as** | Named card with logo | Labeled as custom |
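
One way to use the table is to check whether your server depends on anything a custom connector can't provide. The following is a minimal sketch of that check. The feature labels, `DIRECTORY_ONLY`, and `features_requiring_listing` are hypothetical names for illustration, not Claude settings.

```python
# Hypothetical labels for the table rows where the custom connector column
# offers no equivalent.
DIRECTORY_ONLY = frozenset({
    "in_product_discovery",
    "anthropic_held_credentials",
    "external_link_allowlist",
    "file_transfers",
})


def features_requiring_listing(needed: set) -> list:
    """Return, sorted, the needed features that only a directory listing offers."""
    return sorted(needed & DIRECTORY_ONLY)


# Entry points don't need a listing, so only file transfers is returned.
print(features_requiring_listing({"entry_points", "file_transfers"}))  # ['file_transfers']
```

A non-empty result means you need a listing, but a listing alone may not be enough: some rows add conditions, such as the file transfer requirements.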

## Share an install link

Both directory and custom connectors have a URL you can share from your own documentation, a **Connect to Claude** button, or an onboarding email.

### Directory connector listing URL

After publication, your connector has a permanent listing URL based on its slug:

```text
https://claude.ai/directory/connectors/SLUG
```

For example, `https://claude.ai/directory/connectors/dovetail` opens the Dovetail listing with its description and screenshots. You receive your slug when your submission is approved, and it [can't change afterward](/docs/connectors/building/after-publishing#directory-listing-urls-are-permanent).
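
Because the slug is permanent, you can build a **Connect to Claude** button from it once and reuse it. The following is a minimal sketch that renders the button as a plain HTML link. The helpers `listing_url` and `connect_button` are hypothetical, and the markup is an assumption rather than a required format.

```python
from html import escape
from urllib.parse import quote


def listing_url(slug: str) -> str:
    """Hypothetical helper: build the listing URL for an approved slug."""
    return f"https://claude.ai/directory/connectors/{quote(slug, safe='')}"


def connect_button(href: str) -> str:
    """Hypothetical helper: wrap a URL in an HTML link (assumed markup)."""
    # escape() converts characters such as & and " so the attribute stays valid.
    return f'<a href="{escape(href)}">Connect to Claude</a>'


print(connect_button(listing_url("dovetail")))
# <a href="https://claude.ai/directory/connectors/dovetail">Connect to Claude</a>
```

Escaping the `href` has no effect on a plain listing URL, but it matters if you pass a URL whose query string contains `&`.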

### Custom connector install link

For a connector that isn't in the directory, link to the **Add custom connector** dialog with the name and URL prefilled:

```text
https://claude.ai/customize/connectors?modal=add-custom-connector&connectorName=NAME&connectorUrl=ENCODED_URL
```

The link takes these query parameters:

| Parameter | Description |
| - | - |
| `modal` | Must be `add-custom-connector` |
| `connectorName` | Display name shown to the user |
| `connectorUrl` | Your MCP server URL, [percent-encoded](https://developer.mozilla.org/en-US/docs/Glossary/Percent-encoding) |

For example, an install link for a server at `https://mcp.example.com/` looks like this:

```text
https://claude.ai/customize/connectors?modal=add-custom-connector&connectorName=Example&connectorUrl=https%3A%2F%2Fmcp.example.com%2F
```
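
To avoid encoding the URL by hand, you can generate the link from the three parameters. The following is a minimal sketch using the Python standard library. The `install_link` helper is hypothetical, and percent-encoding `connectorName` as well as `connectorUrl` is an assumption made to keep the query string valid.

```python
from urllib.parse import quote, urlencode

CUSTOM_DIALOG_URL = "https://claude.ai/customize/connectors"


def install_link(name: str, server_url: str) -> str:
    """Hypothetical helper: build a prefilled Add custom connector link."""
    params = {
        "modal": "add-custom-connector",
        "connectorName": name,  # Assumption: encoded the same way as the URL.
        "connectorUrl": server_url,
    }
    # quote_via=quote encodes spaces as %20 instead of +; ":" and "/" become %3A and %2F.
    return f"{CUSTOM_DIALOG_URL}?{urlencode(params, quote_via=quote)}"


print(install_link("Example", "https://mcp.example.com/"))
```

With these inputs, the output matches the example link for `https://mcp.example.com/`. Encoding matters most when the server URL has its own query string, because an unencoded `&` would end the `connectorUrl` value early.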

When a user follows the link, claude.ai opens the dialog with the name and URL prefilled and shows a notice that the values came from an external link. The user reviews the values and confirms before anything is added. A signed-out user is prompted to sign in first and then sees the prefilled dialog.

> [!NOTE]
>
> Install links only prefill the form. They don't bypass the user's review, and they don't grant your server any permissions the user hasn't confirmed.

Organization Owners can use the same parameters on the admin path to prefill the org-wide connector dialog:

```text
https://claude.ai/admin-settings/connectors?modal=add-custom-connector&connectorName=NAME&connectorUrl=ENCODED_URL
```
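
Since the two links share their query parameters, an Owner link can be derived from a user link by changing only the path. The following is a minimal sketch; `to_admin_link` is a hypothetical helper that assumes its input is already a valid user install link.

```python
from urllib.parse import urlsplit


def to_admin_link(user_link: str) -> str:
    """Hypothetical helper: point a user install link at the org-wide dialog."""
    # Assumption: user_link is already a valid, encoded install link.
    parts = urlsplit(user_link)
    # Swap the path and keep the encoded query string untouched.
    return parts._replace(path="/admin-settings/connectors").geturl()


user_link = (
    "https://claude.ai/customize/connectors?modal=add-custom-connector"
    "&connectorName=Example&connectorUrl=https%3A%2F%2Fmcp.example.com%2F"
)
print(to_admin_link(user_link))
```

Leaving the query string as is avoids encoding `connectorUrl` twice, which would turn `%3A` into `%253A`.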

## Understand how listing affects discovery

Only a directory listing makes your connector discoverable inside Claude. Listings elsewhere, including the open MCP Registry, don't.

### Suggested Connectors

Every directory connector is automatically eligible for Suggested Connectors, with no separate opt-in. Claude can then recommend your connector in a chat when it's relevant to the user's task. Custom connectors are never suggested.

### The MCP Registry and the Anthropic Directory

The Anthropic Directory is independent of the open [MCP Registry](https://registry.modelcontextprotocol.io) and the `modelcontextprotocol/servers` GitHub repository. Publishing to either one doesn't surface your server in Claude. To appear in Claude products, submit through the [directory submission form](/docs/connectors/building/submission).

## Listing patterns for enterprise and multi-tenant servers

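You can keep a single directory listing and still serve customers who need elevated permissions or their own server URL, either by pairing the listing with a custom connector or by submitting it with a URL pattern.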

### Offer a listing and a custom connector

One supported pattern is to list a connector in the directory with safe, broadly applicable defaults. You then give enterprise customers a separate URL to add as a custom connector with elevated permissions or tenant-specific configuration. Because that URL is a custom connector, Claude can [mark the connector's open MCP Apps **Unverified**](/docs/connectors/building/testing#test-in-claude-as-a-custom-connector). Document both paths in your own product docs.
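
In practice, your onboarding flow needs to pick one of the two links for each customer. The following is a minimal sketch of that choice. The `Customer` type, `onboarding_link`, the `example` slug, the display name, and the enterprise URL are all hypothetical, and sending enterprise customers to the admin path assumes an Owner adds the connector for the organization.

```python
from dataclasses import dataclass
from typing import Optional
from urllib.parse import quote, urlencode

LISTING_URL = "https://claude.ai/directory/connectors/example"  # Hypothetical slug.
ADMIN_DIALOG_URL = "https://claude.ai/admin-settings/connectors"


@dataclass(frozen=True)
class Customer:
    """Hypothetical customer record."""
    name: str
    enterprise_url: Optional[str] = None  # Set only for enterprise customers.


def onboarding_link(customer: Customer) -> str:
    """Return the listing URL by default, or a prefilled admin link for enterprise."""
    if customer.enterprise_url is None:
        return LISTING_URL
    # Assumption: an Owner adds the enterprise URL org-wide.
    params = {
        "modal": "add-custom-connector",
        "connectorName": "Example Enterprise",  # Hypothetical display name.
        "connectorUrl": customer.enterprise_url,
    }
    return f"{ADMIN_DIALOG_URL}?{urlencode(params, quote_via=quote)}"


print(onboarding_link(Customer("small-team")))
print(onboarding_link(Customer("big-corp", "https://enterprise.mcp.example.com/")))
```

The link only prefills the dialog, so your server still has to decide which authenticated users get the elevated permissions.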

### Per-tenant URLs

If your server URL varies per tenant, such as `{tenant}.mcp.example.com`, submit one directory listing with a URL pattern. Each user enters their own URL when they connect. A listing with a URL pattern can be published only once it has the **Verified** label. See [Servers with per-customer URLs](/docs/connectors/building/authentication#servers-with-per-customer-urls) for how this choice limits your authentication options. Claude [doesn't transfer files](/docs/connectors/building/files#requirements-for-file-transfers) for a listing with a URL pattern.
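
Because each user enters their own URL, it can help to show them the exact value in your product. The following is a minimal sketch that fills in `{tenant}.mcp.example.com`. The `tenant_server_url` helper is hypothetical, and the `https` scheme, root path, and lowercase DNS-label rule for tenant names are assumptions. It doesn't show the pattern syntax used in a directory submission.

```python
import re

# Assumption: a tenant name is one lowercase DNS label of 1 to 63 characters
# that starts and ends with a letter or digit.
TENANT_LABEL = re.compile(r"[a-z0-9]([a-z0-9-]{0,61}[a-z0-9])?")


def tenant_server_url(tenant: str) -> str:
    """Hypothetical helper: build the URL a tenant's users enter when connecting."""
    if not TENANT_LABEL.fullmatch(tenant):
        raise ValueError(f"invalid tenant name: {tenant!r}")
    # Assumption: the server uses https and is served at the root path.
    return f"https://{tenant}.mcp.example.com/"


print(tenant_server_url("acme"))  # https://acme.mcp.example.com/
```

Validating the name first keeps characters such as `/` from changing which host the URL points to.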

## Next steps

* [Authentication for connectors](/docs/connectors/building/authentication): the authentication types available to directory and custom connectors
* [Publish to the directory](/docs/directory/publish): who can submit, what review involves, and where to start
* [Add a connector by URL](/docs/connectors/custom/add-unlisted#add-a-connector-by-url): how users and Owners add a custom connector by URL