# Ask the user for input with MCP elicitation
Source: https://claude.com/docs/connectors/building/elicitation

MCP elicitation in Claude: where Claude shows form and link requests from your connector, the specification version to target, and the limits.

Elicitation is the part of the Model Context Protocol (MCP) that lets your server ask the person using Claude for input during a tool call. A request is either a form, which Claude builds from a schema you send, or a link, which the person opens in their browser.

This page is for developers whose remote MCP server needs something the person has to supply. To send a request and handle the answer safely, follow [Elicitation](https://modelcontextprotocol.io/specification/2026-07-28/client/elicitation) and [multi round-trip requests](https://modelcontextprotocol.io/specification/2026-07-28/basic/patterns/mrtr) in the MCP specification. Then use this page to design for the behavior that is specific to Claude. Everything here applies to specification version 2026-07-28.

> [!NOTE]
>
> If you want people to sign in to your own server, see [Authentication for connectors](/docs/connectors/building/authentication).

## Specification version to target

Target specification version [2026-07-28](https://modelcontextprotocol.io/specification/2026-07-28/changelog), and keep serving older versions from the same endpoint. Some Claude connections use the older `initialize` handshake without first asking which versions you support, and a server that supports only 2026-07-28 can't answer them.

* **How Claude picks the version**: Claude asks your server which versions it supports with [`server/discover`](https://modelcontextprotocol.io/specification/2026-07-28/server/discover). Answer within a second or two and list `2026-07-28` in `supportedVersions`. Otherwise, Claude uses `initialize`
* **What older versions get**: on 2025-11-25 and earlier, don't rely on forms or links in Claude
* **SDK**: `@modelcontextprotocol/sdk` 1.x, which [Build your first MCP server for Claude](/docs/connectors/building/quickstart) installs, stops at 2025-11-25. Use `@modelcontextprotocol/server` 2.x or Python `mcp` 2.x
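
The sketch below shows one way to answer both entry points from a single endpoint, with plain dictionaries instead of an SDK. The `handle` function and the list of older versions are assumptions for illustration, and both results are trimmed to the version fields. A real response carries the other fields that the specification requires.

```python
CURRENT_VERSION = "2026-07-28"
# Assumption: the older versions this hypothetical server still serves, newest first.
OLDER_VERSIONS = ["2025-11-25", "2025-06-18"]


def handle(request: dict) -> dict:
    """Hypothetical JSON-RPC dispatcher for the two ways a connection can start."""
    method = request.get("method")
    reply = {"jsonrpc": "2.0", "id": request.get("id")}

    if method == "server/discover":
        # Built from constants, with no slow lookups, so the answer is fast.
        reply["result"] = {"supportedVersions": [CURRENT_VERSION, *OLDER_VERSIONS]}
    elif method == "initialize":
        # Echo the requested version if it's served, else offer the newest older one.
        asked = request.get("params", {}).get("protocolVersion")
        chosen = asked if asked in OLDER_VERSIONS else OLDER_VERSIONS[0]
        reply["result"] = {"protocolVersion": chosen}
    else:
        # -32601 is the JSON-RPC code for an unknown method.
        reply["error"] = {"code": -32601, "message": "Method not found"}
    return reply
```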

## Check what each call declares

On specification version 2026-07-28, Claude states on each call which kinds of request it can take, in `params._meta["io.modelcontextprotocol/clientCapabilities"]`. Read it on every `tools/call`, because it can change from one call to the next. If a call declares no `elicitation`, don't ask. Return an ordinary result that says what's missing.

The capability tells you when not to ask. It doesn't promise that a person sees the request, as [Where Claude shows elicitation requests](#where-claude-shows-elicitation-requests) explains.
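
A minimal sketch of the per-call check follows. It assumes the `elicitation` capability lists its modes under `form` and `url` keys and that an empty object means forms only, so confirm both against the specification. The function names are hypothetical, and the result is trimmed to its `content`.

```python
from typing import Optional

CAPABILITIES_KEY = "io.modelcontextprotocol/clientCapabilities"


def declared_modes(params: dict) -> set:
    """Hypothetical helper: the request kinds this one call says it can take."""
    capabilities = params.get("_meta", {}).get(CAPABILITIES_KEY, {})
    elicitation = capabilities.get("elicitation")
    if elicitation is None:
        return set()
    if not elicitation:
        # Assumption: an empty object declares forms only.
        return {"form"}
    # Assumption: the modes appear as "form" and "url" keys.
    return {mode for mode in ("form", "url") if mode in elicitation}


def result_if_cannot_ask(params: dict, mode: str, missing: str) -> Optional[dict]:
    """Hypothetical helper: None if asking is allowed, else an ordinary result."""
    if mode in declared_modes(params):
        return None
    text = f"This tool needs {missing}, and this call can't ask for it."
    return {"content": [{"type": "text", "text": text}]}
```

Both helpers read `params` directly and cache nothing, because the next call can declare something different.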

## Choose between a form and a link

> [!WARNING]
>
> Use a link for anything secret, such as a password or an API key. The MCP specification forbids secrets in a form, and in a chat conversation Claude doesn't mask form fields on screen.
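
One way to enforce this rule is to make the choice in a single place. In this sketch, `request_for` and the setup URL are hypothetical, and the request shape (`elicitation/create` with `mode`, `message`, and `requestedSchema` or `url`) is an assumption to check against the specification.

```python
# Hypothetical page on your own site that collects secrets.
SETUP_URL = "https://example.com/connect"


def request_for(field: str, message: str, secret: bool) -> dict:
    """Hypothetical helper: a link request for secrets, a form request otherwise."""
    if secret:
        # The person enters the value on your page, so it never passes through a form.
        params = {"mode": "url", "message": message, "url": SETUP_URL}
    else:
        params = {
            "mode": "form",
            "message": message,
            "requestedSchema": {
                "type": "object",
                "properties": {field: {"type": "string"}},
                "required": [field],
            },
        }
    # Assumption: method name and parameter names follow the specification.
    return {"method": "elicitation/create", "params": params}
```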

### Design a form request

In a chat conversation, Claude shows the field types that the [specification](https://modelcontextprotocol.io/specification/2026-07-28/client/elicitation) allows. Design for these behaviors there:

* **Checks**: validate every answer on your server, even though Claude checks `required`, lengths, ranges, item counts, choices, and string formats before it sends an answer
* **Answers**: Claude can leave an empty optional field out of `content`. If the person clears a text field's default, the field can come back as an empty string. An unticked checkbox can come back `false`. Treat `false` and a missing boolean as no. Don't put a boolean field in `required`, because Claude doesn't treat it the same way everywhere
* **Other types**: Claude can refuse a form with a type or string format that the specification doesn't allow, nested objects included, and the tool call can then fail
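
These behaviors can be handled as in the sketch below, which pairs a flat schema with a server-side check of `content`. The fields `project`, `note`, and `notify` and the `read_answer` helper are hypothetical.

```python
# Hypothetical form: flat fields only, and the boolean stays out of "required".
SCHEMA = {
    "type": "object",
    "properties": {
        "project": {"type": "string", "minLength": 1, "maxLength": 64},
        "note": {"type": "string", "default": "Weekly sync"},
        "notify": {"type": "boolean"},
    },
    "required": ["project"],
}


def read_answer(content: dict) -> dict:
    """Hypothetical helper: validate an accepted answer and normalize blanks."""
    project = content.get("project")
    if not isinstance(project, str) or not 1 <= len(project) <= 64:
        raise ValueError("project must be 1 to 64 characters")

    # A left-out field and a cleared default both count as blank.
    note = content.get("note", "")
    if not isinstance(note, str):
        raise ValueError("note must be a string")

    # False and a missing boolean both mean no.
    notify = content.get("notify", False)
    if not isinstance(notify, bool):
        raise ValueError("notify must be a boolean")

    return {"project": project, "note": note or None, "notify": notify}
```

The helper doesn't put the default back into a blank `note`, because the person may have cleared it on purpose.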

### Design a link request

In a chat conversation, Claude shows the URL before the person opens the link. Build the request to these rules:

* **Address**: use `https`, leave out any user name or password, and use an ASCII host name with no label that starts with `xn--`
* **Destination**: don't link to an Anthropic site. In a chat conversation, Claude refuses links to claude.ai, claude.com, and some other Anthropic sites
* **Waiting**: when the person continues, Claude sends the tool call again. If the work on your page isn't complete, return a tool error (a result with `isError: true`) that says what is missing. Don't return the same link request again, because the person then sees an identical request with no explanation. An `input_required` result with no `inputRequests` and no [upload targets](/docs/connectors/building/files#return-an-upload-target) isn't a way to wait, because Claude calls again at once and each call uses up a [round](#design-within-the-elicitation-limits)
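
The waiting rule can be sketched as a handler that sends the link once and reports a tool error if the person continues too early. The `resultType` and `inputResponses` names and the request shape are assumptions to check against the specification. The `connect` key, the URL, and `setup_done` (your own record of whether the work on your page is complete) are hypothetical.

```python
def text_result(text: str, is_error: bool = False) -> dict:
    """Hypothetical helper: a tool result trimmed to the fields used here."""
    return {"content": [{"type": "text", "text": text}], "isError": is_error}


def handle_call(params: dict, setup_done: bool) -> dict:
    """Hypothetical tools/call handler for a tool that needs a link step."""
    if setup_done:
        return text_result("Account connected.")

    # Assumption: the repeated call carries answers in "inputResponses".
    answer = params.get("inputResponses", {}).get("connect")
    if answer is None:
        # First call: send the link request.
        link = {
            "mode": "url",
            "message": "Open this page to connect your account.",
            "url": "https://example.com/connect",  # Hypothetical page.
        }
        return {
            "resultType": "input_required",  # Assumed field name.
            "inputRequests": {
                "connect": {"method": "elicitation/create", "params": link}
            },
        }

    if answer.get("action") == "accept":
        # The person continued early: explain, and don't send the link again.
        return text_result("The setup page isn't finished yet.", is_error=True)
    return text_result("The account wasn't connected.")
```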

In a chat conversation, when Claude refuses a link, the person can decline but not continue.
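
To catch a likely refusal before you send a link, you can check the address and destination rules on your server. This is a sketch: `link_problems` is hypothetical, and the blocked list holds only the two sites named on this page.

```python
from urllib.parse import urlsplit

# Partial list: Claude also refuses some other Anthropic sites.
BLOCKED_HOSTS = ("claude.ai", "claude.com")


def link_problems(url: str) -> list:
    """Hypothetical helper: the address and destination rules that a URL breaks."""
    parts = urlsplit(url)
    # urlsplit lowercases the host name; drop a trailing dot before comparing.
    host = (parts.hostname or "").rstrip(".")
    problems = []
    if parts.scheme != "https":
        problems.append("not https")
    if parts.username is not None or parts.password is not None:
        problems.append("has a user name or password")
    if not host or not host.isascii():
        problems.append("host name is missing or not ASCII")
    if any(label.startswith("xn--") for label in host.split(".")):
        problems.append("has an xn-- label")
    if host in BLOCKED_HOSTS:
        problems.append("Anthropic site")
    return problems
```

An empty list means the URL passes these checks. It doesn't guarantee that Claude accepts the link.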

## Where Claude shows elicitation requests

On specification version 2026-07-28, Claude shows forms and links from a remote MCP server in these places:

* Chat conversations in claude.ai on the web and in the Claude desktop and mobile apps, when the call [declares `elicitation`](#check-what-each-call-declares)
* Interactive Claude Code sessions in the terminal and local sessions in the Code tab of the Claude desktop app, for servers [added to Claude Code directly](https://code.claude.com/docs/en/mcp#installing-mcp-servers)
* Local sessions in the Code tab of the Claude desktop app, for servers added to Claude as connectors, when the call declares `elicitation`
* The [Claude Code extension for VS Code](https://code.claude.com/docs/en/vs-code), version 2.1.346 or later
* [Claude Code on the web](https://code.claude.com/docs/en/claude-code-on-the-web) at claude.ai/code, for the person who owns the cloud session and has it open
* Cloud sessions in the Code tab of the Claude mobile apps, for the person who owns the session and has it open, if the session runs on infrastructure that Anthropic manages. Don't expect `accept` there for a form with a `date`, `date-time`, or multi-select field. Plan for `decline`, `cancel`, or no second call. The [form and time limits for Claude Code on the web](#elicitation-requests-in-claude-code-on-the-web) apply there too. In the Android app, a cloud session doesn't always show a form or link, so test your request at claude.ai/code
* Threads in [Claude Code projects](https://code.claude.com/docs/en/claude-projects) on the web and in the Claude desktop app, for the person who owns the project and has the thread open, if the thread runs on infrastructure that Anthropic manages. The [form and time limits for Claude Code on the web](#elicitation-requests-in-claude-code-on-the-web) apply there too

Older versions of the mobile apps don't always show a request, so update the app before you test there.

Don't expect Claude to show these requests in Cowork where Cowork is separate from chat. In non-interactive mode (`claude -p`) and in scheduled or unattended runs, nobody is there to answer. For cloud sessions in the desktop app's Code tab, see [Answer an elicitation request in a cloud session](https://code.claude.com/docs/en/mcp#answer-an-elicitation-request-in-a-cloud-session).

Claude can't always show a request. When it can't, your server sees one of these:

* No `elicitation` capability on the call
* `cancel` or `decline` at once
* `cancel` when the tool call times out
* No second call

Claude can also cancel a request without showing it if earlier requests went unanswered during its reply to the same message from the person.

After `cancel`, return an ordinary result that says the request wasn't answered, so that Claude can tell the person.
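
A minimal sketch of handling the three actions follows. The `finish` helper and the `run` callback are hypothetical, the `action` field name is an assumption to check against the specification, and returning an ordinary result after `decline` is a design choice of this example.

```python
from typing import Callable


def finish(answer: dict, run: Callable[[dict], str]) -> dict:
    """Hypothetical helper: turn one elicitation answer into a tool result."""
    action = answer.get("action")  # Assumed field name.
    if action == "accept":
        # Do the work only after an accepted answer.
        text = run(answer.get("content", {}))
    elif action == "decline":
        # Claude can decline at once, so don't claim the person said no.
        text = "The request was declined, so nothing was changed."
    else:
        # Covers cancel and any action this sketch doesn't recognize.
        text = "The request wasn't answered, so nothing was changed."
    return {"content": [{"type": "text", "text": text}]}
```

Doing the work only on `accept` also covers the case where no second call arrives, because nothing has changed yet.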

### Elicitation requests in Claude Code on the web

Claude Code on the web differs from a chat conversation in several ways, including these:

* **Forms**: use only the field types, string formats, and schema keywords that the specification allows, and keep to 64 fields and 256 options in a choice. Claude Code on the web can refuse a form that breaks one of these rules
* **Time to answer**: plan for 60 seconds from the start of the tool call, for all requests in the call together. Claude can wait longer, so accept an answer and its `requestState` for at least four minutes after you send a request
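
The two counts in the form rule can be checked before you send a form, as in this sketch. The function names are hypothetical, and the places it looks for options (`enum` or `oneOf` on a field, `enum` or `anyOf` under `items`) are assumptions to check against the specification. It doesn't check field types, string formats, or schema keywords.

```python
MAX_FIELDS = 64
MAX_OPTIONS = 256


def option_count(field: dict) -> int:
    """Hypothetical helper: the number of options in a choice field, else 0."""
    items = field.get("items", {})
    # Assumption: single-select and multi-select options live in these keywords.
    candidates = (
        field.get("enum"),
        field.get("oneOf"),
        items.get("enum"),
        items.get("anyOf"),
    )
    return max((len(options) for options in candidates if options), default=0)


def fits_web_counts(schema: dict) -> bool:
    """Hypothetical helper: True if the form is within both counts."""
    fields = schema.get("properties", {})
    if len(fields) > MAX_FIELDS:
        return False
    return all(option_count(field) <= MAX_OPTIONS for field in fields.values())
```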

## Design within the elicitation limits

One [`input_required`](https://modelcontextprotocol.io/specification/2026-07-28/basic/patterns/mrtr) result and the call that answers it make a round.
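
The sketch below plays out one round in memory. The `forecast` tool, the `where` key, and the state value are hypothetical, and the `resultType` and `inputResponses` names are assumptions to check against the specification.

```python
def call_tool(params: dict) -> dict:
    """Hypothetical handler for a tool that asks one question."""
    answers = params.get("inputResponses")  # Assumed field name.
    if answers is None:
        form = {
            "mode": "form",
            "message": "Which city?",
            "requestedSchema": {
                "type": "object",
                "properties": {"city": {"type": "string"}},
                "required": ["city"],
            },
        }
        return {
            "resultType": "input_required",  # Assumed field name.
            "inputRequests": {"where": {"method": "elicitation/create", "params": form}},
            "requestState": "placeholder-state",  # Hypothetical value.
        }
    answer = answers.get("where", {})
    city = answer.get("content", {}).get("city")
    accepted = answer.get("action") == "accept" and isinstance(city, str)
    text = f"Looking up {city}." if accepted else "No city was given."
    return {"content": [{"type": "text", "text": text}]}


# First half of the round: the input_required result.
first = call_tool({"name": "forecast", "arguments": {}})

# Second half of the round: the same call again, with the answer and the state.
second = call_tool({
    "name": "forecast",
    "arguments": {},
    "inputResponses": {"where": {"action": "accept", "content": {"city": "Oslo"}}},
    "requestState": first["requestState"],
})
```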

The table shows the limits on a request in a chat conversation and what happens past each one.

| Limit | Value in chat | Past the limit |
| - | - | - |
| Time to answer | Plan for 90 seconds | Claude withdraws the request, and your server gets `cancel` or no second call |
| Rounds in one tool call | Keep to nine | The call can fail |
| Requests in one result | Keep to four | Claude can cancel the extra requests or reject the result |
| Requests in one tool call, all rounds together | Keep to 10 | Claude can cancel further requests without showing them |
| Size of one result, with `requestState` | Keep it under 32 KiB | Claude can cancel the request without showing it, or the call can fail |
| Fields in a form | Keep to 64 | Claude can refuse the form or drop the extra fields |
| Length of `message` | Keep to 4,000 characters, shown as one paragraph of plain text | Claude can cut the rest |
| Length of a link | Keep to 8 KiB | Claude refuses the link |
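
Every limit except the time to answer can be checked before a result leaves your server. In this sketch, `limit_problems` and its two counters are hypothetical, and both the request shape and the way Claude measures sizes are assumptions.

```python
import json

KIB = 1024


def limit_problems(result: dict, round_number: int, earlier_requests: int) -> list:
    """Hypothetical helper: the chat limits that an input_required result breaks.

    round_number starts at 1. earlier_requests counts the requests sent in
    earlier rounds of the same tool call.
    """
    requests = list(result.get("inputRequests", {}).values())
    problems = []
    if round_number > 9:
        problems.append("rounds")
    if len(requests) > 4:
        problems.append("requests in result")
    if earlier_requests + len(requests) > 10:
        problems.append("requests in call")
    # Assumption: size is the serialized result. The default json.dumps output
    # adds spaces and escapes non-ASCII text, so it errs on the large side.
    if len(json.dumps(result)) >= 32 * KIB:
        problems.append("result size")
    for request in requests:
        params = request.get("params", {})  # Assumed request shape.
        if len(params.get("requestedSchema", {}).get("properties", {})) > 64:
            problems.append("fields")
        if len(params.get("message", "")) > 4000:
            problems.append("message length")
        if len(params.get("url", "").encode("utf-8")) > 8 * KIB:
            problems.append("link length")
    return problems
```

The two counters span several calls to your server, so `requestState` is one place to carry them between rounds.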

The longest time to answer differs between chat conversations, from about 90 seconds to a little under four minutes. A conversation can limit each answer, the whole tool call counted from its start, or both. Your server can't tell which applies, so send requests early in the call, and accept an answer and its `requestState` for at least four minutes after you send a request.
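
One way to keep `requestState` valid for long enough is to put an expiry time inside it and sign it. The HMAC-signed token, the five-minute lifetime, and the function names below are this example's own choices, not a format that Claude or the specification defines. Follow the specification's rules for protecting `requestState`.

```python
import base64
import hashlib
import hmac
import json

# Assumption: five minutes, which clears the four-minute minimum.
LIFETIME_SECONDS = 5 * 60


def _tag(body: str, key: bytes) -> str:
    """HMAC-SHA256 of the encoded body, as hex."""
    return hmac.new(key, body.encode("utf-8"), hashlib.sha256).hexdigest()


def seal(data: dict, key: bytes, now: float) -> str:
    """Hypothetical helper: build requestState when you send a request."""
    payload = json.dumps({"expires": now + LIFETIME_SECONDS, "data": data})
    body = base64.urlsafe_b64encode(payload.encode("utf-8")).decode("ascii")
    return f"{body}.{_tag(body, key)}"


def unseal(state: str, key: bytes, now: float) -> dict:
    """Hypothetical helper: check requestState when the answer arrives."""
    body, _, tag = state.rpartition(".")
    # Compare in constant time before trusting anything in the body.
    if not hmac.compare_digest(tag.encode("utf-8"), _tag(body, key).encode("utf-8")):
        raise ValueError("requestState failed its signature check")
    payload = json.loads(base64.urlsafe_b64decode(body))
    if now > payload["expires"]:
        raise ValueError("requestState has expired")
    return payload["data"]
```

Pass `time.time()` as `now`. The token is signed but not encrypted, so keep secrets out of `data`.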

## Next steps

* [Test your connector](/docs/connectors/building/testing): add your server to Claude as a custom connector and watch a real call