# Enterprise Managed Auth for connectors
Source: https://claude.com/docs/connectors/building/enterprise-managed-auth

Let organizations connect their users to your connector automatically. Accept identity assertions from their identity provider or from Claude so that users skip the OAuth consent screen.

> [!NOTE]
>
> Enterprise Managed Auth is available on Claude Team and Enterprise plans. Anthropic marks only [Verified](/docs/connectors/verification#verified) directory listings as supporting it.

Enterprise Managed Auth (EMA) lets organizations connect their users to your MCP server without sending each user through an OAuth consent screen. After an administrator sets it up, Claude connects the organization's users to your connector automatically. Claude calls this feature auto-connect, and the connector directory shows an **Auto-connect** label on listings marked as supporting it.

To support auto-connect:

1. [Accept and validate identity assertions](#authorization-server-requirements) at your authorization server
2. [Let customer administrators register a trusted issuer](#support-customer-administrators)
3. [Add express admin setup](#support-express-admin-setup) (recommended)
4. [Test your implementation](#test-your-implementation)
5. [Declare support on your listing](#launch-checklist)

## Understand how Enterprise Managed Auth works

Claude presents your authorization server with a signed JSON Web Token (JWT) called an identity assertion. Your authorization server validates it and returns an access token. Your MCP server receives the same kind of bearer token it would after the interactive OAuth flow.

![Sequence diagram with three participants: Claude, your authorization server, and your MCP server. The user is already signed in to Claude. 1, Claude sends POST /token to your authorization server with the jwt-bearer grant and the signed JWT assertion. 2, your authorization server checks that iss is an issuer registered for the workspace, fetches that issuer's keys, and verifies the signature. 3, it validates typ, aud, client_id, exp, and jti. 4, it returns an access_token to Claude. 5, Claude sends the tool call to your MCP server with the Bearer access_token. 6, your MCP server returns the tool result to Claude. Requests are solid arrows and responses are dashed arrows.](https://mintcdn.com/claude-ai/hjDGaIW4eX8P8HJ_/images/connectors/enterprise-managed-auth-exchange.svg?fit=max\&auto=format\&n=hjDGaIW4eX8P8HJ_\&q=85\&s=2e78c849cdf08f683293ace1eaa9ba61)

The flow is defined by the [MCP enterprise managed authorization extension](https://modelcontextprotocol.io/extensions/auth/enterprise-managed-authorization), and the identity assertion is based on the [Identity Assertion JWT Authorization Grant (ID-JAG)](https://datatracker.ietf.org/doc/draft-ietf-oauth-identity-assertion-authz-grant/).

### Who issues the identity assertion

Each customer workspace, meaning the customer's tenant in your product, trusts one or more issuers of identity assertions. Each issuer is one of these kinds:

* **Identity provider-issued**: the customer's identity provider issues and signs the assertion under its own issuer URL, for a user who signed in to Claude through the organization's single sign-on (SSO).
* **Claude-issued**: Claude issues and signs the assertion under an issuer URL that belongs to the customer's Claude organization. The URL has the form `https://identity.anthropic.com/issuers/<issuer-id>`, where `<issuer-id>` differs for each Claude organization and isn't the organization's ID.

The token format and the exchange at your token endpoint are the same for both kinds.

Identity provider-issued assertions work with Okta today. If you accept them, build for any identity provider:

* Let each workspace's administrators register their own issuer URL, and don't limit it to Okta domains. Issuer URLs can include a path.
* Get the signing keys through the issuer's discovery document, and run the [same validation checks](#validate-the-identity-assertion) for every issuer.
* Keep provider names out of your setting names and error messages. In your [setup documentation](#provide-setup-documentation), put the general steps first, then a short section for each provider.
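
Key discovery can stay provider-neutral because it needs only the issuer URL. This is a minimal sketch, assuming a hypothetical `fetch_json` HTTPS client that returns parsed JSON. The function name and the `https` requirement on `jwks_uri` are assumptions for the example.

```python
from collections.abc import Callable
from urllib.parse import urlsplit


def signing_keys(issuer: str, fetch_json: Callable[[str], dict]) -> dict[str, dict]:
    """Return the issuer's public keys, indexed by `kid`.

    Hypothetical helper. `fetch_json` is an assumed HTTPS client. Call this
    only after `issuer` has matched a trusted issuer exactly.
    """
    # Append to the whole issuer URL so that any path is kept.
    config = fetch_json(issuer.rstrip("/") + "/.well-known/openid-configuration")
    if config.get("issuer") != issuer:
        raise ValueError("discovery document names a different issuer")

    # Assumption: refuse a key set that isn't served over https.
    jwks_uri = config.get("jwks_uri")
    if not isinstance(jwks_uri, str) or urlsplit(jwks_uri).scheme != "https":
        raise ValueError("jwks_uri is missing or isn't https")

    keys = fetch_json(jwks_uri).get("keys", [])
    return {key["kid"]: key for key in keys if "kid" in key}
```

Nothing in the function names a provider, so the same code serves an Okta issuer, another identity provider, or a Claude issuer.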

## Prerequisites

Before you add Enterprise Managed Auth, make sure that:

* Your MCP server implements [MCP authorization](https://modelcontextprotocol.io/specification/draft/basic/authorization), including Protected Resource Metadata discovery, and meets Claude's [authentication requirements](/docs/connectors/building/authentication).
* Your authorization server registers Claude through a [Client ID Metadata Document](/docs/connectors/building/authentication#dcr-and-cimd-details) or a [client that Anthropic set up for your server's URL](/docs/connectors/building/authentication#which-credentials-claude-uses-when-several-are-set). Dynamic Client Registration (DCR) isn't supported.

Enterprise Managed Auth sign-ins don't use a client ID and secret that you entered in the developer portal. If Claude is registered with you that way, email `mcp-review@anthropic.com` with your listing's name and its exact server URLs. Don't put the secret in the email.

Enterprise Managed Auth works with [lazy authentication](/docs/connectors/building/lazy-authentication) and doesn't apply to authless servers.

### Servers behind an MCP tunnel

Auto-connect works for a server behind an [MCP tunnel](https://platform.claude.com/docs/en/agents-and-tools/mcp-tunnels/overview) only when your authorization server is on the same tunnel. Both `issuer` and `token_endpoint` must use a hostname on the connector's tunnel domain.

These examples are for a connector at `https://docs.abc123.tunnel.anthropic.com/mcp`, whose tunnel domain is `abc123.tunnel.anthropic.com`:

| `issuer` host | `token_endpoint` host | What Claude does |
| - | - | - |
| `docs.abc123.tunnel.anthropic.com` | `docs.abc123.tunnel.anthropic.com` | Signs users in |
| `auth.abc123.tunnel.anthropic.com` | `auth.abc123.tunnel.anthropic.com` | Signs users in |
| `auth.xyz789.tunnel.anthropic.com` | `auth.xyz789.tunnel.anthropic.com` | Refuses the sign-in |
| `auth.abc123.tunnel.anthropic.com` | `auth.example.com` | Refuses the sign-in |
| `auth.example.com` or `auth.example.corp` | Any host | Refuses the sign-in |
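
You can check your own metadata against the rule in the table before you test in Claude. This is a minimal sketch, not Claude's check. It assumes that the tunnel domain is the connector's hostname without its first label, as in the example above, and both function names are hypothetical.

```python
from urllib.parse import urlsplit


def tunnel_domain(connector_url: str) -> str:
    """Assumption: the tunnel domain is the hostname minus its first label."""
    host = urlsplit(connector_url).hostname or ""
    return host.partition(".")[2]


def on_connector_tunnel(connector_url: str, issuer: str, token_endpoint: str) -> bool:
    """Hypothetical helper: True when both URLs use the connector's tunnel domain."""
    domain = tunnel_domain(connector_url)
    if not domain:
        return False
    # The leading dot stops "evilabc123.tunnel..." from matching "abc123.tunnel...".
    suffix = "." + domain
    return all(
        (urlsplit(url).hostname or "").endswith(suffix)
        for url in (issuer, token_endpoint)
    )
```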

In addition to the [authorization server requirements](#authorization-server-requirements), make these changes:

* **Publish tunnel URLs in your metadata**: [route your authorization server through the tunnel](https://platform.claude.com/docs/en/agents-and-tools/mcp-tunnels/claude-enterprise/oauth#route-the-authorization-server-through-the-tunnel), then [publish split metadata](https://platform.claude.com/docs/en/agents-and-tools/mcp-tunnels/claude-enterprise/oauth#publish-split-metadata), with URLs in lowercase and no port. Auto-connect ignores the values under [**Tunnel OAuth configuration**](https://platform.claude.com/docs/en/agents-and-tools/mcp-tunnels/claude-enterprise/oauth#set-the-tunnel-oauth-configuration).
* **Publish the connector's tunnel URL as `resource`**: if your Protected Resource Metadata names an internal hostname, Claude sends the origin of the connector's tunnel URL instead.
* **Allow outbound HTTPS**: your authorization server must reach the issuer (`identity.anthropic.com` or your identity provider) for keys, and `claude.ai` if it uses Claude's Client ID Metadata Document.
* **Register a client for Claude**: accept Claude's [Client ID Metadata Document](/docs/connectors/building/authentication#dcr-and-cimd-details), or create a client for the administrator to enter as [**Your own OAuth client**](/docs/connectors/custom/add-unlisted#choose-authentication-settings). Dynamic Client Registration isn't supported.

## Authorization server requirements

If you use a hosted identity platform, confirm that it supports the JWT bearer grant ([RFC 7523](https://datatracker.ietf.org/doc/html/rfc7523)), runs every check in [Validate the identity assertion](#validate-the-identity-assertion), and can trust an issuer URL that doesn't belong to the customer's identity provider.

**1. Advertise the JWT bearer grant**

Accept `urn:ietf:params:oauth:grant-type:jwt-bearer` at your token endpoint, and list it in `grant_types_supported` in your [authorization server metadata (RFC 8414)](https://datatracker.ietf.org/doc/html/rfc8414). List the ID-JAG grant profile in `authorization_grant_profiles_supported` too:

```json {7,9-11} theme={null}
{
  "issuer": "https://auth.example.com",
  "token_endpoint": "https://auth.example.com/token",
  "grant_types_supported": [
    "authorization_code",
    "refresh_token",
    "urn:ietf:params:oauth:grant-type:jwt-bearer"
  ],
  "authorization_grant_profiles_supported": [
    "urn:ietf:params:oauth:grant-profile:id-jag"
  ]
}
```

Your metadata must also meet these conditions:

* `issuer` matches the URL Claude fetched the metadata from ([RFC 8414 section 3.3](https://datatracker.ietf.org/doc/html/rfc8414#section-3.3))
* `token_endpoint` is on the same registrable domain as `issuer`, such as `https://api.example.com/token` for the issuer `https://www.example.com`

Don't change `issuer` later, even by a trailing slash. A change stops Claude-issued sign-ins for customers who are already set up.
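
A deployment check can catch these metadata mistakes before customers do. This is a minimal sketch with hypothetical function names. It assumes the RFC 8414 well-known path, and it approximates the registrable domain as the last two labels, which is wrong for suffixes such as `co.uk`, so use a Public Suffix List library in production.

```python
from urllib.parse import urlsplit

JWT_BEARER = "urn:ietf:params:oauth:grant-type:jwt-bearer"
ID_JAG = "urn:ietf:params:oauth:grant-profile:id-jag"


def metadata_url(issuer: str) -> str:
    """RFC 8414: insert the well-known segment between the host and the path."""
    parts = urlsplit(issuer)
    path = parts.path.rstrip("/")
    return f"{parts.scheme}://{parts.netloc}/.well-known/oauth-authorization-server{path}"


def registrable_domain(url: str) -> str:
    """Assumption: last two labels only. Not valid for suffixes such as co.uk."""
    return ".".join((urlsplit(url).hostname or "").split(".")[-2:])


def metadata_problems(fetched_from: str, metadata: dict, launched_issuer: str) -> list[str]:
    """Hypothetical check. `launched_issuer` is the issuer customers set up against."""
    issuer = metadata.get("issuer", "")
    problems = []
    if JWT_BEARER not in metadata.get("grant_types_supported", []):
        problems.append("JWT bearer grant not listed")
    if ID_JAG not in metadata.get("authorization_grant_profiles_supported", []):
        problems.append("ID-JAG profile not listed")
    if metadata_url(issuer) != fetched_from:
        problems.append("issuer doesn't match the metadata URL")
    if registrable_domain(metadata.get("token_endpoint", "")) != registrable_domain(issuer):
        problems.append("token_endpoint is on another domain")
    # An exact comparison catches a trailing slash added after launch.
    if issuer != launched_issuer:
        problems.append("issuer changed")
    return problems
```

An issuer with and without a trailing slash maps to the same metadata URL, which is why the sketch compares against the launched value separately.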

**2. Accept the token request**

Claude sends a form-encoded `POST` to your token endpoint and doesn't follow redirects. This example leaves out client authentication and splits the body across lines for readability:

```http {5-7} theme={null}
POST /token HTTP/1.1
Host: auth.example.com
Content-Type: application/x-www-form-urlencoded

grant_type=urn:ietf:params:oauth:grant-type:jwt-bearer
&assertion=eyJhbGciOi...
&client_id=your-registered-client-id
&scope=read%20write
&resource=https://mcp.example.com
```

The `client_id` is the client Claude is registered under, which for a Client ID Metadata Document is the document's URL. If that client has a secret or key, require it on this request:

* **Client secret**: accept `client_secret_post`, because Claude sends the secret in the request body.
* **Signed client assertion**: if you use Claude's Client ID Metadata Document and list `private_key_jwt` in `token_endpoint_auth_methods_supported`, Claude uses the client ID `https://claude.ai/oauth/mcp-oauth-client-metadata/confidential_client`. Accept that client ID as well as the public document's URL, and verify the client assertion with the keys at the `jwks_uri` in the `confidential_client` document.
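
Parsing the request and enforcing `client_secret_post` can be sketched as follows. The names `parse_token_request`, `OAuthError`, and `client_secrets` are hypothetical. The sketch assumes one value per parameter, although RFC 8707 allows a repeated `resource`, and it leaves out `private_key_jwt`.

```python
import hmac
from typing import Optional
from urllib.parse import parse_qs

JWT_BEARER = "urn:ietf:params:oauth:grant-type:jwt-bearer"


class OAuthError(Exception):
    """Hypothetical error type whose message is the OAuth `error` code."""


def parse_token_request(body: str, client_secrets: dict[str, Optional[str]]) -> dict[str, str]:
    """Return the form fields once the grant type and the client check out.

    Assumption: `client_secrets` maps each registered client ID to its secret,
    or to None for a public client. A real server would store only hashes.
    """
    fields = parse_qs(body, keep_blank_values=True)
    # Assumption: no parameter is repeated.
    if any(len(values) != 1 for values in fields.values()):
        raise OAuthError("invalid_request")
    form = {name: values[0] for name, values in fields.items()}

    if form.get("grant_type") != JWT_BEARER:
        raise OAuthError("unsupported_grant_type")
    if not form.get("assertion"):
        raise OAuthError("invalid_request")
    if form.get("client_id") not in client_secrets:
        raise OAuthError("invalid_client")

    # client_secret_post: the secret arrives in the request body.
    expected = client_secrets[form["client_id"]]
    if expected is not None:
        presented = form.get("client_secret", "")
        if not hmac.compare_digest(presented.encode(), expected.encode()):
            raise OAuthError("invalid_client")
    return form
```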

**3. Return an access token**

[Validate the assertion](#validate-the-identity-assertion), [find the user](#find-the-user), and return a standard OAuth token response. Include `expires_in`, and don't issue a refresh token for this grant. Keep issuing refresh tokens in the interactive OAuth flow, which relies on them.

When the access token expires, Claude exchanges a new assertion without any user interaction, so a short lifetime such as one hour works.

When a user is removed from the customer's Claude organization, Claude stops signing Claude-issued assertions for them. Access tokens you already issued stay valid until they expire, so their lifetime bounds how long that user keeps access.
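
The response differs from the interactive flow's only in the missing refresh token. This is a minimal sketch, assuming opaque random tokens and a hypothetical `token_response` helper. Storing the token and binding it to a user, workspace, and MCP server is left out.

```python
import secrets

JWT_BEARER = "urn:ietf:params:oauth:grant-type:jwt-bearer"


def token_response(grant_type: str, scope: str = "", lifetime: int = 3600) -> dict:
    """Hypothetical helper that builds the token response for a user sign-in."""
    response = {
        "access_token": secrets.token_urlsafe(32),  # Assumption: opaque tokens.
        "token_type": "Bearer",
        "expires_in": lifetime,  # Seconds. 3600 is the one-hour example above.
    }
    if scope:
        response["scope"] = scope
    # Only the interactive flow gets a refresh token. For the JWT bearer grant,
    # Claude exchanges a new assertion instead.
    if grant_type in ("authorization_code", "refresh_token"):
        response["refresh_token"] = secrets.token_urlsafe(32)
    return response
```

With a one-hour lifetime, a token issued just before a user is removed works for at most one more hour. A refresh token would remove that bound.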

### Identity assertion claims

This example shows the decoded payload of a Claude-issued assertion:

```json theme={null}
{
  "iss": "https://identity.anthropic.com/issuers/<issuer-id>",
  "sub": "abcdefghijklmnopqrstuvwxyz",
  "email": "alex@example.com",
  "aud": ["https://auth.example.com"],
  "client_id": "your-registered-client-id",
  "resource": "https://mcp.example.com",
  "scope": "read write",
  "aud_tenant": "your-tenant-id",
  "iat": 1790000000,
  "exp": 1790000045,
  "jti": "ABCDEFGHIJKLMNOPQRSTUVWXYZ"
}
```

An identity provider can leave out `email` and `resource`, and set a different lifetime. Either kind of assertion can leave out `scope` and `aud_tenant`. These claims need extra handling:

* **`aud_tenant`**: your ID for the customer's workspace, used when `iss` alone doesn't identify one. For Claude-issued assertions, administrators enter it in Claude. For identity provider-issued assertions, they enter it in their identity provider if it has a field for it. Claude doesn't check the value, so use it only to choose the workspace.
* **`client_id`**: for identity provider-issued assertions, the customer's identity provider sets this claim, and it must match the client ID that Claude presents to you. Name that client ID in your [setup documentation](#provide-setup-documentation). Adding `private_key_jwt` to your metadata or removing it can change that client ID and stop these sign-ins until administrators update it, so tell them first.
* **`resource`**: the MCP server the access token is for. In Claude-issued assertions, it's the `resource` from that server's Protected Resource Metadata. If Claude can't fetch that metadata, or the value has a query or names another server, Claude sends the origin of the server's URL instead. If none of your servers publishes that origin as its `resource`, the assertion fails the [**Resource** check](#validate-the-identity-assertion). An identity provider can send an array or a value that the administrator entered. Name your `resource` in your [setup documentation](#provide-setup-documentation), and tell administrators before you start checking the claim.
* **`auth_time`, `amr`, and `acr`**: optional in Claude-issued assertions. `auth_time` is the time the identity provider authenticated the user or, otherwise, the time the user signed in to Claude. Claude passes on `amr` and `acr` unchanged from the identity provider. A missing `amr` doesn't mean the user skipped multi-factor authentication.
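
Reading the optional claims into one shape keeps later code from assuming that a claim is present or is a single string. This is a minimal sketch, and the `OptionalClaims` type and its field names are assumptions.

```python
from dataclasses import dataclass
from typing import Optional


@dataclass(frozen=True)
class OptionalClaims:
    """Hypothetical view of the claims that an assertion can leave out."""

    email: Optional[str]
    resources: tuple[str, ...]
    scopes: tuple[str, ...]
    tenant: Optional[str]  # Use only to choose the workspace.
    amr: Optional[tuple[str, ...]]  # None means unknown, not "no MFA".


def read_optional_claims(claims: dict) -> OptionalClaims:
    # An identity provider can send `resource` as a string or an array.
    resource = claims.get("resource", [])
    resources = (resource,) if isinstance(resource, str) else tuple(resource)
    amr = claims.get("amr")
    return OptionalClaims(
        email=claims.get("email"),
        resources=resources,
        scopes=tuple(claims.get("scope", "").split()),  # Space-separated list.
        tenant=claims.get("aud_tenant"),
        amr=None if amr is None else tuple(amr),
    )
```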

### Validate the identity assertion

> [!WARNING]
>
> Use the JWT validation built into your authorization server product, or its vendor's library, rather than writing your own signature verification.

First, find the one workspace the assertion is for. If you use tenant IDs and the assertion carries `aud_tenant`, take the workspace it names. Otherwise, take the workspace that registered `iss`, and reject the assertion unless exactly one workspace did.
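
This step can be sketched together with the exact issuer match that must follow it. The `Workspace` type, its fields, and `InvalidGrant` are hypothetical, and the sketch assumes an in-memory list in place of a database. The claims aren't verified yet at this point, so they only select a workspace.

```python
from dataclasses import dataclass


class InvalidGrant(Exception):
    """Hypothetical error that the token endpoint returns as `invalid_grant`."""


@dataclass(frozen=True)
class Workspace:
    """Hypothetical workspace record."""

    tenant_id: str
    trusted_issuers: frozenset[str]
    ema_enabled: bool = True


def resolve_workspace(
    claims: dict, workspaces: list[Workspace], use_tenant_ids: bool = True
) -> Workspace:
    issuer = claims.get("iss")
    if not isinstance(issuer, str):
        raise InvalidGrant("iss is missing")

    tenant = claims.get("aud_tenant")
    if use_tenant_ids and tenant is not None:
        matches = [w for w in workspaces if w.tenant_id == tenant]
    else:
        matches = [w for w in workspaces if issuer in w.trusted_issuers]
    if len(matches) != 1:
        raise InvalidGrant("assertion doesn't identify exactly one workspace")

    # Set membership compares the whole URL, path included. This also refuses
    # an aud_tenant that names a workspace that never registered the issuer.
    workspace = matches[0]
    if not workspace.ema_enabled or issuer not in workspace.trusted_issuers:
        raise InvalidGrant("issuer isn't trusted by this workspace")
    return workspace
```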

Then run these checks in order on every token request. Return `invalid_target` when the request's `resource` parameter fails its check, and `invalid_grant` for any other failure:

1. **Issuer**: `iss` is an exact string match for a trusted issuer of that workspace. **Match the entire issuer URL, including its path, not just the host.** Claude issuer URLs differ only in the path, so a prefix or host match admits other customers' users. Check this before you fetch any keys.
2. **Keys**: fetch `<iss>/.well-known/openid-configuration`, confirm that its `issuer` equals `iss`, and fetch the key set from its `jwks_uri`. A Claude issuer's document isn't a full OpenID Connect configuration, so read `issuer` and `jwks_uri` from it yourself. Ignore any key or key URL in the assertion's header, and don't pin a key. Cache keys as the response headers allow, and fetch them again when you see an unknown `kid`.
3. **Signature**: the signature verifies against a key from that key set. Accept ES256 and RS256, and reject every other `alg`, including `none` and HMAC algorithms such as HS256.
4. **Type**: the `typ` header is `oauth-id-jag+jwt`. Check it yourself if your library doesn't.
5. **Audience**: `aud` is your authorization server's `issuer`, exactly as published, as a string or as an array with one element.
6. **Client**: the `client_id` claim equals the `client_id` of this request.
7. **Subject**: a `sub` claim is present.
8. **Time**: `exp` hasn't passed and `iat` isn't in the future. Allow at most 60 seconds of clock skew.
9. **Replay**: accept each `jti` from an issuer once, and remember it until `exp` plus your clock skew. Reject the request if `jti` is missing or you can't check it.
10. **Resource**: compare resource URLs in full, but ignore a trailing slash, host letter case, and a default port.
    * Each value in the `resource` claim matches the `resource` that one of your MCP servers publishes, staging included.
    * The request's `resource` parameter ([RFC 8707](https://www.rfc-editor.org/rfc/rfc8707)) matches a server the claim names, or any of your servers if there's no claim.
    * Issue the token only for the parameter's server, or for a server the claim names if there's no parameter.
    * A request with neither a claim nor a parameter passes this check.
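
Checks 4 through 10 work on the decoded header and claims. This is a minimal sketch, assuming that checks 1 through 3 have passed and that your JWT library verified the signature. All function names are hypothetical. The `seen` dictionary stands in for a shared store with an atomic insert, and refusing an empty `resource` array is an assumption.

```python
from typing import Optional
from urllib.parse import urlsplit

SKEW = 60  # Seconds of allowed clock skew.


class OAuthError(Exception):
    """Hypothetical error type that carries the OAuth `error` code."""

    def __init__(self, error: str, description: str):
        super().__init__(description)
        self.error = error


def require(condition: object, description: str) -> None:
    if not condition:
        raise OAuthError("invalid_grant", description)


def check_claims(header: dict, claims: dict, client_id: str, own_issuer: str,
                 seen: dict, now: float) -> None:
    """Checks 4 to 9. Assumption: the signature is already verified."""
    require(header.get("typ") == "oauth-id-jag+jwt", "wrong typ")
    require(claims.get("aud") in (own_issuer, [own_issuer]), "wrong aud")
    require(claims.get("client_id") == client_id, "wrong client_id")
    require(claims.get("sub"), "sub is missing")

    exp, iat = claims.get("exp"), claims.get("iat")
    require(all(isinstance(t, (int, float)) for t in (exp, iat)), "exp or iat is missing")
    require(now < exp + SKEW, "assertion expired")
    require(iat <= now + SKEW, "iat is in the future")

    jti = claims.get("jti")
    require(isinstance(jti, str) and jti, "jti is missing")
    # Key on the issuer too, because each issuer has its own jti values.
    key = (claims["iss"], jti)
    require(key not in seen, "jti was already used")
    seen[key] = exp + SKEW  # The entry can be evicted after this time.


def canonical(url: object) -> Optional[str]:
    """Ignore a trailing slash, host letter case, and a default port."""
    if not isinstance(url, str):
        return None
    try:
        parts = urlsplit(url)
    except ValueError:
        return None
    default_port = {"https": ":443", "http": ":80"}.get(parts.scheme, "")
    netloc = parts.netloc.lower().removesuffix(default_port)
    return parts._replace(netloc=netloc, path=parts.path.removesuffix("/")).geturl()


def check_resource(claim: object, parameter: Optional[str], published: list[str]) -> set:
    """Check 10. Return the servers the token can be issued for."""
    servers = {canonical(url) for url in published}
    named = set()
    if claim is not None:
        named = {canonical(v) for v in (claim if isinstance(claim, list) else [claim])}
        # Assumption: an empty array fails, as does any unpublished value.
        require(named and named <= servers, "resource claim names an unknown server")
    if parameter is None:
        return named  # Empty when the request has neither claim nor parameter.
    if canonical(parameter) not in (named or servers):
        raise OAuthError("invalid_target", "resource parameter isn't allowed")
    return {canonical(parameter)}
```

If several instances serve your token endpoint, they need to share the `jti` store. Otherwise an assertion can be replayed against a different instance.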

### Find the user

Look the user up among the members of the workspace the assertion resolved to, and issue the access token for that workspace only. Choose the lookup by `iss`. A Claude issuer URL has the exact host `identity.anthropic.com`:

* **Identity provider-issued**: find the user by `iss` and `sub` together. The ID-JAG format requires `sub` to match the subject your product receives when that user signs in through SSO.
* **Claude-issued**: find the user by `email`, not by `sub`, which is opaque and optional to store. Compare the whole address, ignore letter case, and keep dots and plus tags.

A Claude-issued assertion names a current member of the issuer's Claude organization by the address of their Claude account. If no workspace member has that address, reject the request, or create the user only when the workspace has verified the address's domain with your service.

When you reject a valid assertion of either kind because the user isn't a member of the workspace or has no seat in it, return `access_denied` ([ID-JAG section 4.4.3](https://www.ietf.org/archive/id/draft-ietf-oauth-identity-assertion-authz-grant-06.html#section-4.4.3)). Name the cause in `error_description`, which administrators see when they test the connection.

> [!WARNING]
>
> Sign a user in by `email` only when your service has verified that user's email address, or when the address is on an email domain the workspace has verified. An issuer URL isn't a secret, so someone can register another customer's issuer URL in a workspace they control. They can also register an identity provider of their own, which can put any address in `email`.
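
The two lookups and the verification rule can be sketched together. The `Member` and `Workspace` types are hypothetical, the sketch never creates users, and returning `invalid_grant` for an unverified address is an assumption.

```python
from dataclasses import dataclass, field
from urllib.parse import urlsplit


class OAuthError(Exception):
    """Hypothetical error type. args holds (error, error_description)."""


@dataclass
class Member:
    """Hypothetical member record."""

    user_id: str
    email: str
    email_verified: bool = False
    has_seat: bool = True
    sso_subjects: set = field(default_factory=set)  # Pairs of (iss, sub).


@dataclass
class Workspace:
    """Hypothetical workspace record. Domains are stored in lowercase."""

    members: list
    verified_domains: set = field(default_factory=set)


def find_user(claims: dict, workspace: Workspace) -> Member:
    """Assumption: `claims` passed validation and resolved to `workspace`."""
    if urlsplit(claims["iss"]).hostname == "identity.anthropic.com":
        # Claude-issued: compare the whole address and ignore only letter case.
        email = claims.get("email", "").lower()
        if "@" not in email:
            raise OAuthError("invalid_grant", "email is missing")
        member = next((m for m in workspace.members if m.email.lower() == email), None)
        domain_verified = email.rpartition("@")[2] in workspace.verified_domains
        if member and not (member.email_verified or domain_verified):
            # Assumption: the error code for this case.
            raise OAuthError("invalid_grant", "email address isn't verified")
    else:
        # Identity provider-issued: iss and sub together, never email.
        subject = (claims["iss"], claims["sub"])
        member = next((m for m in workspace.members if subject in m.sso_subjects), None)

    if member is None:
        raise OAuthError("access_denied", "user isn't a member of this workspace")
    if not member.has_seat:
        raise OAuthError("access_denied", "user has no seat in this workspace")
    return member
```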

## Support customer administrators

A customer's administrator registers trusted issuers in your admin settings, or from Claude through [express admin setup](#support-express-admin-setup), which is recommended.

### Admin settings in your product

Give each workspace's administrators, and only them, these settings:

* **On or off**: a control that turns Enterprise Managed Auth on or off for the workspace.
* **Trusted issuer URLs**: a field to add and remove issuer URLs. Require `https`, and allow Claude issuer URLs. Each Claude organization has its own issuer, so allowing more than one helps customers with several organizations.
* **Tenant ID**: your ID for the workspace, if you use one, shown so that administrators can copy it.
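
Because `iss` is matched as an exact string, the issuer field should validate each URL without rewriting it. This is a minimal sketch with hypothetical names. Refusing a query or fragment follows the RFC 8414 definition of an issuer identifier, and refusing embedded credentials is an assumption.

```python
from urllib.parse import urlsplit


def clean_issuer(raw: str) -> str:
    """Hypothetical validator for one entry in the trusted issuer field."""
    url = raw.strip()  # Drop pasted whitespace, and change nothing else.
    parts = urlsplit(url)
    if parts.scheme != "https" or not parts.hostname:
        raise ValueError("issuer URL must use https")
    # Assumption: credentials in the URL are refused along with query and fragment.
    if parts.query or parts.fragment or "@" in parts.netloc:
        raise ValueError("issuer URL can't have a query, fragment, or credentials")
    return url


def set_trusted_issuers(settings: dict, actor_is_admin: bool, urls: list[str]) -> None:
    """Replace the issuer list in a hypothetical `settings` record."""
    if not actor_is_admin:
        raise PermissionError("only workspace administrators can change issuers")
    # Every entry is validated before the assignment, so a bad one changes nothing.
    settings["trusted_issuers"] = sorted({clean_issuer(url) for url in urls})
```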

### Provide setup documentation

Publish a guide that walks administrators through your [admin settings](#admin-settings-in-your-product), including how to enter a Claude issuer URL. Add its URL to [your directory listing](/docs/connectors/building/managing-your-listing), and Claude shows the link during auto-connect setup.

### Okta Integration Network apps

If your product has an app in the Okta Integration Network, work with Okta to enable Cross App Access (XAA) for it. Without it, customers need to create a custom Okta app for your product.

## Support express admin setup

Express admin setup is optional but recommended. The administrator clicks **Connect** in Claude's auto-connect setup and approves one consent screen. Claude then sends you the issuer URL, and you return your tenant ID if you use one. It works for both kinds of assertion.

### What to build for express admin setup

After your server meets the [authorization server requirements](#authorization-server-requirements), add these:

1. **A new scope**: support `ema_issuer:manage`, which allows turning on Enterprise Managed Auth and setting the trusted issuer for one workspace. List it in `scopes_supported` in your authorization server metadata so that Claude shows the **Connect** button. If you prefer not to advertise it, email `mcp-review@anthropic.com` to have your listing marked instead.
2. **A grant for Claude only**: issue the scope only to the client you registered for Claude or to `https://claude.ai/oauth/mcp-oauth-client-metadata`, plus its `/confidential_client` form if you list `private_key_jwt`. Match the client ID and redirect URI in full, and never grant the scope to a request that didn't ask for it. To have Claude use the `/confidential_client` form for the setup, email `mcp-review@anthropic.com` with your issuer URL. Until Anthropic confirms the change, keep granting the scope to the client Claude uses today.
3. **A consent screen**: name the workspace, say what approval turns on, and let only the workspace's administrators approve.
4. **Your issuer in the redirect**: include `iss` ([RFC 9207](https://www.rfc-editor.org/rfc/rfc9207)), set to your metadata's `issuer`, in every redirect back to Claude. Set `authorization_response_iss_parameter_supported` to `true` in your metadata.
5. **One extra token response field**: return `ema_setup_endpoint`, an `https` URL on the same origin as your issuer, token endpoint, or MCP server. Return no refresh token.
6. **A setup endpoint**: accept a `PUT` with `ema_issuer`, store it as the only trusted issuer of the token's workspace, turn on Enterprise Managed Auth, and return your tenant ID as `aud_tenant` if you use one. Say on the consent screen that approval replaces any current issuers. If you allow several issuers, administrators add the others in your [admin settings](#admin-settings-in-your-product).
7. **Checks on every call**: the token carries the scope, the approver administers the workspace, no other customer's workspace has registered the issuer, and the issuer passes your admin settings checks. Accept Claude issuer URLs, which are `https` URLs with the exact host `identity.anthropic.com` and the path `/issuers/<issuer-id>`. If the workspace has single sign-on set up, also accept the issuer URL of the identity provider account that it signs in through. Refuse any other issuer, even when an administrator approved the request.
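
Items 2 through 4 decide who gets the scope and what the redirect carries. This is a minimal sketch with hypothetical names. It assumes the issuer and redirect URI from this page's examples, and a redirect URI that has no query of its own.

```python
from urllib.parse import urlencode

SETUP_SCOPE = "ema_issuer:manage"
ISSUER = "https://auth.example.com"  # Assumption: your metadata's `issuer`.

# Hypothetical registry of the clients allowed the scope and their redirect URIs.
SETUP_CLIENTS = {
    "https://claude.ai/oauth/mcp-oauth-client-metadata": {
        "https://claude.ai/api/mcp/auth_callback",
    },
}


def may_grant_setup_scope(request: dict, approver_is_admin: bool) -> bool:
    """True only for an explicit request from an allowed client, approved by an admin."""
    requested = SETUP_SCOPE in request.get("scope", "").split()
    # Dictionary and set lookups match the client ID and redirect URI in full.
    allowed_uris = SETUP_CLIENTS.get(request.get("client_id"), set())
    return requested and request.get("redirect_uri") in allowed_uris and approver_is_admin


def redirect_location(redirect_uri: str, state: str, **result: str) -> str:
    """Build the redirect for a `code=...` or `error=...` result, always with `iss`."""
    # Assumption: redirect_uri is already validated and has no query.
    return redirect_uri + "?" + urlencode({**result, "state": state, "iss": ISSUER})
```

Sending both success and error redirects through one function makes it harder to leave `iss` out of either.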

### Express admin setup requests

Claude starts with an authorization request for the setup scope, shown here with placeholder values and line breaks for readability:

```http theme={null}
GET /authorize?response_type=code
  &client_id=your-registered-client-id
  &redirect_uri=https://claude.ai/api/mcp/auth_callback
  &scope=ema_issuer:manage
  &resource=https://mcp.example.com
  &state=opaque-value
  &code_challenge=pkce-challenge&code_challenge_method=S256
```

Claude exchanges the code at your token endpoint, and your response names the setup endpoint:

```json {6} theme={null}
{
  "access_token": "setup-access-token",
  "token_type": "Bearer",
  "expires_in": 300,
  "scope": "ema_issuer:manage",
  "ema_setup_endpoint": "https://auth.example.com/ema/trusted-issuer"
}
```
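
The code exchange verifies the `S256` challenge (RFC 7636) and returns a setup endpoint on an allowed origin. This is a minimal sketch with hypothetical function names. It assumes opaque tokens and leaves out the lookup of the authorization code.

```python
import base64
import hashlib
import hmac
import secrets
from urllib.parse import urlsplit


def pkce_matches(code_verifier: str, code_challenge: str) -> bool:
    """S256: the challenge is the unpadded base64url SHA-256 of the verifier."""
    digest = hashlib.sha256(code_verifier.encode()).digest()
    expected = base64.urlsafe_b64encode(digest).rstrip(b"=")
    return hmac.compare_digest(expected, code_challenge.encode())


def origin(url: str) -> tuple:
    """Scheme, host, and port. Assumption: all URLs are https, so 443 is the default."""
    parts = urlsplit(url)
    return parts.scheme, parts.hostname, parts.port or 443


def setup_token_response(setup_endpoint: str, own_urls: list[str]) -> dict:
    """Hypothetical helper. `own_urls` holds the issuer, token endpoint, and MCP server."""
    if urlsplit(setup_endpoint).scheme != "https":
        raise ValueError("ema_setup_endpoint must use https")
    if origin(setup_endpoint) not in {origin(url) for url in own_urls}:
        raise ValueError("ema_setup_endpoint is on another origin")
    # No refresh_token field for this scope.
    return {
        "access_token": secrets.token_urlsafe(32),  # Assumption: opaque tokens.
        "token_type": "Bearer",
        "expires_in": 300,
        "scope": "ema_issuer:manage",
        "ema_setup_endpoint": setup_endpoint,
    }
```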

Claude sends the issuer once, without following redirects. This example shows the request followed by a successful response:

```http theme={null}
PUT /ema/trusted-issuer HTTP/1.1
Host: auth.example.com
Authorization: Bearer setup-access-token
Content-Type: application/json

{"ema_issuer": "https://identity.anthropic.com/issuers/<issuer-id>"}

HTTP/1.1 200 OK
Content-Type: application/json

{"aud_tenant": "your-tenant-id"}
```

To refuse, change nothing and return a `4xx` status with `error` and `error_description`, which Claude shows to the administrator. Use `access_denied` when the user doesn't administer the workspace and `issuer_in_use` when another customer's workspace has registered the issuer.

Claude uses the access token once and doesn't store it. For Claude-issued assertions, Claude fills in the tenant ID you returned. For identity provider-issued assertions, the administrator enters the tenant ID in their identity provider.
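
The setup endpoint's logic can be sketched without a web framework. The `Workspace` type and the token fields are hypothetical. The specific `4xx` statuses, the `insufficient_scope` and `invalid_request` codes, and treating the issuer ID as a single path segment are assumptions. Your own admin settings checks are left out.

```python
import re
from dataclasses import dataclass, field
from typing import Optional

# Assumption: the issuer ID is one path segment.
CLAUDE_ISSUER = re.compile(r"https://identity\.anthropic\.com/issuers/[^/?#\s]+")


@dataclass
class Workspace:
    """Hypothetical workspace record."""

    tenant_id: str
    customer_id: str
    admins: set
    sso_issuer: Optional[str] = None
    trusted_issuers: set = field(default_factory=set)
    ema_enabled: bool = False


def refuse(status: int, error: str, description: str) -> tuple[int, dict]:
    return status, {"error": error, "error_description": description}


def put_trusted_issuer(token: dict, body: dict, workspaces: dict) -> tuple[int, dict]:
    """Handle the PUT. Assumption: `token` is a valid, unexpired token record."""
    if "ema_issuer:manage" not in token["scope"].split():
        return refuse(403, "insufficient_scope", "Token lacks the setup scope.")
    workspace = workspaces[token["tenant_id"]]
    if token["approver"] not in workspace.admins:
        return refuse(403, "access_denied", "You don't administer this workspace.")

    issuer = body.get("ema_issuer")
    allowed = isinstance(issuer, str) and (
        CLAUDE_ISSUER.fullmatch(issuer) or issuer == workspace.sso_issuer
    )
    if not allowed:
        return refuse(400, "invalid_request", "This issuer isn't allowed.")
    if any(
        issuer in other.trusted_issuers and other.customer_id != workspace.customer_id
        for other in workspaces.values()
    ):
        return refuse(409, "issuer_in_use", "Another customer registered this issuer.")

    # Nothing changes until every check has passed. The new issuer replaces the rest.
    workspace.trusted_issuers = {issuer}
    workspace.ema_enabled = True
    return 200, {"aud_tenant": workspace.tenant_id}
```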

## Test your implementation

While you develop, point Okta's [Cross App Access sandbox](https://xaa.dev) at your authorization server. It tests the JWT bearer grant and metadata discovery without a Claude organization.

Then test end to end from a Claude organization on a Team or Enterprise plan, signed in as an Owner or Primary Owner. Use your company's organization or [create a Team organization](https://support.claude.com/en/articles/9267247-get-started-with-the-team-plan) for testing.

### Choose a test organization

Pick the organization by the kind of assertion you're testing:

* **Claude-issued**: test this first. The organization needs no SSO, verified domain, or identity provider.
* **Identity provider-issued**: use an organization that signs in to Claude through Okta, where you can test both kinds. To create one, get an Okta org from the [Integrator Free Plan](https://developer.okta.com/signup/), then [verify a domain and set up SSO](https://support.claude.com/en/articles/13132885-set-up-single-sign-on-sso) for your Team organization. Give each test user an address on that domain, and sign in to Claude through SSO before you test.

### Add your connector and run the connection test

**1. Add your MCP server as a custom connector**

[Add the connector for the organization](/docs/connectors/custom/add-unlisted#add-the-connector-for-the-organization). If your server is already in the [Connectors Directory](/docs/connectors/directory), use a different URL from your listing's, such as a staging deployment. A connector at your listing's URL shows the **Auto-connect** row only after Anthropic marks your listing as supporting Enterprise Managed Auth or enables it for your organization.

To test at the URL of a published listing before it's marked, add the connector to the organization that owns the listing. Then open the listing in the [developer portal](https://claude.ai/directory/manage). On the **Auto-connect** card, click **Set up auto-connect** next to **Test in your organization** to open the setup.

To test at that URL from another organization, add the custom connector in an organization that hasn't added your connector from the directory. Then email `mcp-review@anthropic.com` to have Enterprise Managed Auth enabled for that organization. Include your listing's name, whether you need a tenant ID, and the **Organization ID** from [**Organization settings > Organization and access**](https://claude.ai/admin-settings/organization).

**2. Open the auto-connect setup**

Open the connector, and click **Set up** on the **Auto-connect** row. If the connector has tabs, the row is on the **Configuration** tab. Under **Identity source**, choose **IdP-managed** (identity provider-issued) or **Claude-issued**.

For **IdP-managed**, follow the first step under **Setup guide** to register Claude and your connector in Okta. See Okta's [Cross App Access guide for AI agents](https://developer.okta.com/docs/guides/xaa-agent-to-app/main/) for the Okta Admin Console steps.

**3. Register the issuer in your test workspace**

If you support express admin setup, click **Connect**. If the button doesn't show, check that your metadata lists the `ema_issuer:manage` scope and, if you use Claude's Client ID Metadata Document, lists `none` in `token_endpoint_auth_methods_supported`.

Otherwise, register the issuer URL in your test workspace. For **Claude-issued**, copy the **Issuer URL** that the setup shows, and enter your workspace's ID in **Tenant ID** if you use one.
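
The two metadata conditions for the **Connect** button are easy to script. This is a minimal sketch with a hypothetical function name. It covers only those two conditions and doesn't reproduce Claude's own logic.

```python
def connect_button_gaps(metadata: dict, uses_cimd: bool) -> list[str]:
    """Hypothetical check: list what the authorization server metadata is missing.

    `uses_cimd` is True when you use Claude's Client ID Metadata Document.
    """
    gaps = []
    if "ema_issuer:manage" not in metadata.get("scopes_supported", []):
        gaps.append("add ema_issuer:manage to scopes_supported")
    # The `none` method is needed only with the Client ID Metadata Document.
    auth_methods = metadata.get("token_endpoint_auth_methods_supported", [])
    if uses_cimd and "none" not in auth_methods:
        gaps.append("add none to token_endpoint_auth_methods_supported")
    return gaps
```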

**4. Run the connection test**

Click **Test connection** under **Connection status**. The test shows which step failed, what Claude sent and received, and the assertion's decoded claims.

### Cases to check before launch

Check that an assertion from a registered issuer signs the right user in, both with `resource` and without it. Then check that your server refuses:

* An `iss` that no workspace registered, including one that differs from a registered issuer only in its path
* An `iss` that a workspace removed or replaced
* An `iss` that several workspaces registered, when no `aud_tenant` picks one
* An `aud_tenant` that names a workspace that hasn't registered the `iss`
* An assertion presented a second time
* An `aud` that isn't your authorization server's issuer
* A `resource` claim or parameter that isn't one of your servers, even when the other one is
* A Claude-issued assertion for an address your service hasn't verified, on a domain the workspace hasn't verified
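
Several of these cases differ from a valid request in one value, so they suit a table-driven test. This is a minimal sketch that covers only those cases. It assumes a test issuer you control and a hypothetical `exchange` function that signs the claims, posts them to your token endpoint, and returns the OAuth `error` code, or `None` on success.

```python
import uuid
from collections.abc import Callable
from typing import Optional

# Hypothetical signature: exchange(claims, resource_parameter) -> error code or None.
Exchange = Callable[[dict, str], Optional[str]]
UNKNOWN = "https://unknown.example"  # Assumption: not one of your URLs.


def failed_cases(good: dict, other_tenant: str, exchange: Exchange) -> list[str]:
    """Return the names of the cases that the server handled incorrectly.

    `good` is a valid claim set with a string `resource`. `other_tenant` names
    a workspace that hasn't registered the issuer in `good`.
    """
    resource = good["resource"]
    # Each case: name, claim overrides, resource parameter, expected error.
    cases = [
        ("iss differs in path", {"iss": good["iss"] + "-other"}, resource, "invalid_grant"),
        ("wrong aud_tenant", {"aud_tenant": other_tenant}, resource, "invalid_grant"),
        ("wrong aud", {"aud": UNKNOWN}, resource, "invalid_grant"),
        ("wrong resource claim", {"resource": UNKNOWN}, resource, "invalid_grant"),
        ("wrong resource parameter", {}, UNKNOWN, "invalid_target"),
    ]
    failures = []
    for name, overrides, parameter, expected in cases:
        # A fresh jti keeps the replay check from hiding the case under test.
        claims = {**good, "jti": uuid.uuid4().hex, **overrides}
        if exchange(claims, parameter) != expected:
            failures.append(name)

    # Replay: the first use must succeed and the second must be refused.
    claims = {**good, "jti": uuid.uuid4().hex}
    if exchange(claims, resource) is not None:
        failures.append("valid assertion")
    if exchange(claims, resource) != "invalid_grant":
        failures.append("replayed assertion")
    return failures
```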

For express admin setup, check that an administrator gets a passing connection test with each kind of issuer, and that every redirect back to Claude carries `iss` as your metadata advertises. Check that a run with a different issuer replaces the current ones. Then check that your server refuses:

* The scope, when the approver isn't a workspace administrator
* The scope, for another client or a redirect URI that doesn't match in full
* The scope in an ordinary sign-in, and that sign-in's token at the setup endpoint
* An issuer registered to another customer's workspace
* An issuer that is neither a Claude issuer URL nor the workspace's own single sign-on issuer

## Launch checklist

Anthropic marks only Verified listings as supporting Enterprise Managed Auth, and [Connector verification](/docs/connectors/verification#list-your-own-connector) explains how a listing becomes Verified. Before you declare support, confirm that:

* Every [case to check before launch](#cases-to-check-before-launch) passes for each kind of assertion your server accepts
* Your admin settings let a customer's administrator set trusted issuers
* Your listing and your setup documentation are published

Then declare support in the [developer portal](https://claude.ai/directory/manage):

1. Open your listing, and click **Declare support** on the **Auto-connect** card
2. Select **My server accepts ID-JAG tokens (jwt-bearer grant)**, which checks your server's metadata
3. Under **Identity sources your server accepts**, select **IdP-managed**, **Claude-issued**, or both
4. If you selected **Claude-issued** and use tenant IDs (`aud_tenant`), set **Tenant ID field in Claude-issued setup** to **Required** or **Optional**
5. Enter your setup documentation's URL in **Setup guide for admins**, and save

Anthropic may review the declaration before marking your listing, and always does if your metadata doesn't list the ID-JAG grant profile.

## Related resources

* [Authentication for connectors](/docs/connectors/building/authentication): baseline OAuth requirements your server must already meet
* [Lazy authentication](/docs/connectors/building/lazy-authentication): ask users to sign in only when Claude reaches a tool that needs their account
* [Test your connector](/docs/connectors/building/testing): verify your connector works end to end in Claude
* [Troubleshoot your connector](/docs/connectors/building/troubleshooting): diagnose common authentication and connection issues