# Support file uploads and downloads
Source: https://claude.com/docs/connectors/building/files

Let a tool on your MCP server receive files from Claude and return files to it: requirements, host approval, uploads, downloads, limits, and testing.

File transfers let a tool on your MCP server receive a user's file from Claude (an upload) or return a file to Claude (a download). For example, when a user asks Claude to save a PDF to a folder in your product, your tool receives the PDF. When a user asks for an export from your product, your tool returns the export.

This page is for developers whose remote MCP server already works as a connector in Claude. File transfers use an experimental MCP extension, [File Uploads and Downloads](https://github.com/modelcontextprotocol/experimental-ext-file-uploads/blob/main/specification/draft/file-uploads.md) (`io.modelcontextprotocol/files`). Expect breaking changes to the extension.

> [!NOTE]
>
> These cases are covered on other pages:
>
> * **Saving a file from an MCP App's view to the user's device**: see [Download files from your MCP App](/docs/connectors/building/mcp-apps/download-files)
> * **Which Claude apps, plans, and organizations have file transfers**: see [Send files to connected apps and save files from them](https://support.claude.com/en/articles/18534325-send-files-to-connected-apps-and-save-files-from-them)
> * **Building your first MCP server**: see [Build your first MCP server for Claude](/docs/connectors/building/quickstart)

First, [check the requirements](#requirements-for-file-transfers) and [advertise the extension](#advertise-the-extension). Then build uploads, downloads, or both:

* **Uploads**: [receive a file in a tool](#receive-a-file-in-a-tool)
* **Downloads**: [return a file from a tool](#return-a-file-from-a-tool)

## Requirements for file transfers

Before you build, check that your connector, server, storage, and account meet these requirements:

* **Directory listing**: Claude transfers files for connectors that people add from the [Connectors Directory](/docs/connectors/directory). The address that they connect to must exactly match an address on your listing. Adding your server by URL doesn't link the connector to your listing. If a connector isn't linked, Claude sends it no files and removes any files from its tools' results. Your server receives no error.
* **Server URL**: your listing needs one URL that every user connects to, or a fixed set under [**Multiple URLs**](/docs/connectors/building/authentication#servers-with-per-customer-urls). If each customer enters their own URL, such as with a **URL pattern**, Claude doesn't transfer files.
* **MCP revision**: serve [MCP revision 2026-07-28](https://modelcontextprotocol.io/specification/2026-07-28) over Streamable HTTP, along with the revisions that you serve today
* **Library**: use a version that supports revision 2026-07-28. To receive uploads, it must also let a tool return an `input_required` result with your own `_meta`. See the tested versions under [SDK support for file transfers](#sdk-support-for-file-transfers). Version 1.32.2 of `@modelcontextprotocol/sdk`, the package that the [quickstart](/docs/connectors/building/quickstart) uses, supports neither uploads nor downloads.
* **Storage**: for uploads, your storage must accept a whole file in one `PUT` or `POST` request. For downloads, it must serve a file to a `GET` request, in byte ranges if it can.
* **Approved hosts**: Anthropic must approve the hosts that store your connector's files. Your connector needs at least one approved host, even if every file goes through your MCP server. [Request approval for your hosts](#request-approval-for-your-hosts) before you build on them. Claude can also get files from your MCP server's own host, and send files to it with [`include` credentials](#targets-with-include-credentials). Claude refuses a URL on any other host, on an IP address, or on another company's storage or CDN host that all its customers share.
* **Account for testing**: use a Claude account that has access to file transfers. Use made-up files in your tests, not real ones.
  * If the account doesn't have access, or you aren't sure, email `mcp-review@anthropic.com` with the account's email address and ask to turn on file transfers for testing. For a Team or Enterprise organization, include the **Organization ID** from [**Organization settings > Organization and access**](https://claude.ai/admin-settings/organization).
  * On Team and Enterprise plans, an Owner must also go to [**Organization settings > Connectors**](https://claude.ai/admin-settings/connectors). Under **File transfers**, the Owner turns on the **File uploads to connectors** toggle, the **File downloads from connectors** toggle, or both.
  * Some organizations can't use file transfers, such as those with HIPAA settings, zero data retention, customer-managed encryption keys, an IP allowlist, or a default workspace that keeps data outside the US.

### Request approval for your hosts

Before Claude transfers files for a listing, Anthropic approves the listing's hosts. If your connector isn't listed yet, [submit it](/docs/connectors/building/submission) first. Approved hosts work for everyone who uses your connector and has file transfers, so [show file tools only to your test accounts](#test-in-claude-code) until you're ready to launch.

Request approval in the developer portal, with an account that can [manage your listing](/docs/connectors/building/managing-your-listing#access-the-dashboard):

1. Go to [claude.ai/directory/manage](https://claude.ai/directory/manage), open your connector, and select the **Settings** tab
2. Under **File hosts**, click the **Add hosts** (**+**) button. If the section says that requests aren't available for your organization, email your listing's name and hosts to `directory@anthropic.com` instead.
3. Enter the full name of each host that Claude sends files to or gets files from, up to 50 across all regions. If files go through your MCP server, include its host. If your storage generates host names, enter a wildcard, such as `*.downloads.example.com`.
4. Click the **Submit for review** button

Each host shows as **In review** until a reviewer decides, and then as **Approved** or **Not approved**. If a host shows **Needs your reply** or **Not approved**, click the status to answer the reviewer or see the reason. After approval, allow five minutes before you use a new host. To remove a host, click the trash can button on its row. A reviewer approves removals too.

Anthropic approves a host when it can confirm that you control it:

* **Your MCP server's domain**: the request is enough
* **Another domain of yours**: your own website or documentation shows that the domain is yours
* **Wildcard**, such as `*.downloads.example.com`: the domain is yours, and you control every name under it. Add `downloads.example.com` separately if you use it.
* **Bucket or account host on a storage provider's domain**: enter the exact host name. A reviewer can ask you to confirm that it's yours. If the portal refuses the host, serve the files from a host on your own domain.

An approval covers the server URLs that your listing had when it was approved. If you add or change a server URL, your hosts show as **Paused** and Claude stops transferring files. Under **File hosts**, click the **Request a review** button to have them approved for the new URL.
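
Because Claude refuses a URL on a host that isn't approved, other than your MCP server's own host for downloads and for uploads with `include` credentials, it can help to check each URL against your own copy of the approved list before you return it. This is a minimal sketch. `APPROVED_HOSTS` and `host_is_approved` are hypothetical names.

```python
from urllib.parse import urlsplit

# Hypothetical: your copy of the hosts that show as Approved in the portal.
APPROVED_HOSTS = ["upload.example.com", "*.downloads.example.com"]


def host_is_approved(url: str, approved: list) -> bool:
    """Return True if the URL's host matches an entry in the approved list."""
    host = (urlsplit(url).hostname or "").lower()
    for entry in approved:
        entry = entry.lower()
        if entry.startswith("*."):
            suffix = entry[1:]  # For example ".downloads.example.com"
            if host.endswith(suffix):
                return True
        elif host == entry:
            return True
    return False
```

The wildcard entry doesn't match `downloads.example.com` itself, which needs its own entry.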

### URLs, headers, and fields of a target

A target is an object in your server's response that says where Claude sends or gets one file. In each upload target and download target, follow these rules:

* **Address**: use `https` on port 443 and a host name that resolves to public IPv4 addresses, with a certificate from a public certificate authority. Use TLS 1.3, or TLS 1.2 with an ECDHE suite that uses AES-GCM or ChaCha20-Poly1305. Use a host on a domain that you own where you can.
* **Authorization**: make the URL carry its own authorization, such as a short-lived signature, and set the target's `credentials` field to `"omit"`. If you sign the URL with temporary credentials, such as a cloud role's, use ones that last at least as long as the URL. Anyone who has the URL can use it until it expires, so limit each URL to one file and one direction: either the upload or the download. For a URL on your MCP server itself, see [targets with `include` credentials](#targets-with-include-credentials).
* **Characters**: percent-encode spaces and other characters that a URL's query can't contain, and leave out `#`
* **Headers**: in the target's `headers` field, list only the headers that your storage needs, each name once. Headers that Claude refuses include `Authorization`, `Cookie`, `Host`, `Content-Length`, `Date`, and `User-Agent`.
* **Fields**: add no fields that the extension doesn't define
* **Logs**: keep target URLs, target headers, form fields, inline file data, and an upload's [`requestState`](#return-an-upload-target) out of logs, traces, and error reports
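
One way to follow the logging rule is to mask those values before a request or response reaches your logger. This is a minimal sketch with hypothetical names, `SECRET_KEYS` and `redact`. It assumes that you log parsed JSON and that the field names on this page are the ones to hide.

```python
# Assumption: these keys hold URLs, headers, form fields, file bytes, or state.
SECRET_KEYS = {"url", "headers", "form", "data", "requestState"}


def redact(value):
    """Return a copy of a parsed JSON value with the secret keys masked."""
    if isinstance(value, dict):
        return {
            key: "[redacted]" if key in SECRET_KEYS else redact(item)
            for key, item in value.items()
        }
    if isinstance(value, list):
        return [redact(item) for item in value]
    return value
```

The sketch matches keys only. It also masks an error's `data`, and it doesn't find a URL inside other text, such as an exception's message.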

If a target's host, query, header, or field breaks a rule, expect these results:

* **Upload**: Claude refuses your server's whole response, including the targets for other files
* **Download**: Claude leaves that target's file out of the result, or replaces the result with an error

Have your storage answer at the target's URL directly. A redirect fails the transfer. Don't put a sign-in page, a bot challenge, or a filter on `User-Agent` or source address in front of the URL.
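
One bad upload target fails the whole response, so you might check targets in your tests or before you respond. This is a minimal sketch, and `target_problems` is a hypothetical name. It checks only the upload fields and refused headers named on this page, so compare both with the extension's specification. It doesn't check DNS, certificates, TLS, or redirects.

```python
import ipaddress
import re
from urllib.parse import urlsplit

# The upload target fields that this page mentions.
UPLOAD_FIELDS = {"fileId", "url", "method", "headers", "credentials", "form"}
# The headers that Claude refuses include these.
REFUSED_HEADERS = {"authorization", "cookie", "host", "content-length", "date", "user-agent"}
# Characters that RFC 3986 allows in a query, plus percent-encoded bytes.
VALID_QUERY = re.compile(r"(?:[A-Za-z0-9\-._~!$&'()*+,;=:@/?]|%[0-9A-Fa-f]{2})*")


def is_ip_address(host: str) -> bool:
    try:
        ipaddress.ip_address(host)
    except ValueError:
        return False
    return True


def target_problems(target: dict) -> list:
    """Return a description of each rule that an upload target breaks."""
    problems = []
    url = target["url"]
    parts = urlsplit(url)
    if parts.scheme != "https" or parts.port not in (None, 443):
        problems.append("not https on port 443")
    if is_ip_address(parts.hostname or ""):
        problems.append("host is an IP address")
    if "#" in url:
        problems.append("URL has a #")
    if " " in url or not VALID_QUERY.fullmatch(parts.query):
        problems.append("characters need percent-encoding")
    # Header names are case-insensitive, so compare them in lowercase.
    names = [name.lower() for name in target.get("headers", {})]
    if len(names) != len(set(names)):
        problems.append("repeated header name")
    problems += [f"refused header: {name}" for name in sorted(REFUSED_HEADERS & set(names))]
    problems += [f"unknown field: {name}" for name in sorted(set(target) - UPLOAD_FIELDS)]
    return problems
```

The descriptions leave out the URL and the header values, so you can log them.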

### Targets with `include` credentials

If a target's URL has the same scheme, host, and port as your connector's address, you can set `credentials` to `"include"`. Claude then sends or gets the file with the `Authorization` header that it sent on the tool call. For an `include` target, follow these rules:

* **Application**: name a URL that your MCP server's own application serves. Don't name one that another application on the same host serves, because that application would receive the user's token.
* **User**: check that the token belongs to the user that you issued the target to
* **Token lifetime**: a large upload can reach your server 20 minutes after the tool call, with that call's token. If your server might refuse the token by then, such as because it has expired, use `"omit"` for large files.
* **Several uploads**: use `"omit"` if you return several upload targets. With `"include"`, Claude has to start each upload within five minutes of your response. It can send the files one after another, so a later upload can miss that window.
* **Large downloads**: use `"omit"` for a large file. With `"include"`, Claude gets the whole file in one `GET` and doesn't resume it.
* **Refusal**: use `"omit"` if Claude calls your server without an `Authorization` header, or if your listing says that the connector handles personal health data. Claude refuses `include` targets in these cases, and for some other connectors.
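
These rules can be combined into one decision that falls back to `"omit"`. This is a minimal sketch. The function and parameter names are hypothetical, and the 10 MiB cutoff for a large file is an assumption that you should tune to your token lifetime. Claude can still refuse `include` for a connector that passes every check here.

```python
from urllib.parse import urlsplit

# Assumption: this page doesn't define "large", so pick your own cutoff.
LARGE_FILE_BYTES = 10 * 1024 * 1024


def origin(url: str) -> tuple:
    """Return the scheme, host, and port, with the default port filled in."""
    parts = urlsplit(url)
    default_port = 443 if parts.scheme == "https" else 80
    return parts.scheme, parts.hostname, parts.port or default_port


def choose_credentials(
    target_url: str,
    connector_url: str,
    *,
    size: int,
    target_count: int,
    call_has_authorization: bool,
    handles_health_data: bool,
) -> str:
    """Return "include" only for one small file on the connector's own origin."""
    can_include = (
        origin(target_url) == origin(connector_url)
        and size <= LARGE_FILE_BYTES
        and target_count == 1
        and call_has_authorization
        and not handles_health_data
    )
    return "include" if can_include else "omit"
```

When the result is `"omit"`, the URL has to carry its own authorization, so sign it before you return it.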

## Advertise the extension

In your response to `server/discover`, list `io.modelcontextprotocol/files` under `capabilities.extensions`. If you take uploads, set it to `{ "upload": {} }`. If you only return files, set it to `{}`. `download` is a client setting, so leave it out. This example leaves out the response's other members:

```json theme={null}
{
  "supportedVersions": ["2026-07-28"],
  "capabilities": {
    "extensions": {
      "io.modelcontextprotocol/files": { "upload": {} }
    }
  }
}
```

Answer `server/discover` well within two seconds, in the same way on every instance of your server. Give every account the same response, unless you turn on revision 2026-07-28 account by account. In that case, respond to the accounts that don't have it with [error `-32022`](https://modelcontextprotocol.io/specification/2026-07-28/basic/versioning), as a JSON body with HTTP status `400`. In `data.supported`, list the revisions that they can use.

Neither that error nor a `401` for a missing or expired token stops file transfers for other accounts. If any instance responds with another error, such as `-32601`, Claude can stop using the extension with your server, even for other accounts, for about a day after the last error.
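
If you turn on the revision account by account, the two responses might look like this minimal sketch. `answer_discover`, the older revision in `OLDER_REVISIONS`, and the error's message are assumptions. The sketch leaves out the other members of both responses, so check the specification for the rest.

```python
FILES = "io.modelcontextprotocol/files"
NEW_REVISION = "2026-07-28"
# Assumption: replace this list with the revisions that you serve today.
OLDER_REVISIONS = ["2025-06-18"]


def answer_discover(request_id, account_has_new_revision: bool) -> tuple:
    """Return the HTTP status and the JSON body for server/discover."""
    if not account_has_new_revision:
        # -32022 doesn't stop file transfers for other accounts. -32601 can.
        error = {
            "code": -32022,
            "message": "This account can't use the requested revision.",  # Hypothetical text
            "data": {"supported": OLDER_REVISIONS},
        }
        return 400, {"jsonrpc": "2.0", "id": request_id, "error": error}
    result = {
        "supportedVersions": [NEW_REVISION],
        # Use {} in place of {"upload": {}} if you only return files.
        "capabilities": {"extensions": {FILES: {"upload": {}}}},
    }
    return 200, {"jsonrpc": "2.0", "id": request_id, "result": result}
```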

### Check what each call declares

In `params._meta`, each `tools/call` request of revision 2026-07-28 can declare that the client supports `upload`, `download`, both, or neither. Treat a request of an older revision as declaring neither. Read the declaration on every call. If the declaration has a `revision` field with a value that you don't know, treat the extension as not declared. This `_meta` value declares both:

```json theme={null}
{
  "io.modelcontextprotocol/clientCapabilities": {
    "extensions": {
      "io.modelcontextprotocol/files": { "upload": {}, "download": {} }
    }
  }
}
```

If a call doesn't declare what a tool needs, respond in this way:

* **You advertise `upload`, the call doesn't declare it, and a [file argument](#mark-the-file-argument) has a `size` above 0 and no `data`**: return error `-32021` and don't run the tool. `data` is the extension's field for a file's bytes in the call itself. Claude doesn't send it in a call that declares `upload`.
* **The call doesn't declare `download`**: respond without a download target. In `content`, say that no file was delivered and, if you can, where the user can get it. If the tool can't work without the download, return error `-32021` and don't run the tool.

Name what is missing in the error's `data.requiredCapabilities`. On a call of revision 2026-07-28, send the error as a JSON body with HTTP status `400`. This example leaves out `jsonrpc` and `id`:

```json theme={null}
{
  "error": {
    "code": -32021,
    "message": "This app can't send files to this connector, so the tool didn't run.",
    "data": {
      "requiredCapabilities": {
        "extensions": { "io.modelcontextprotocol/files": { "upload": {} } }
      }
    }
  }
}
```
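
Without an SDK, reading the declaration and building this error might look like the following minimal sketch. `declared_directions` and `capability_error` are hypothetical names. The sketch assumes that you already know the call's MCP revision and that your server knows no value of the extension's `revision` field.

```python
FILES = "io.modelcontextprotocol/files"
CAPABILITIES = "io.modelcontextprotocol/clientCapabilities"


def declared_directions(params: dict, mcp_revision: str) -> set:
    """Return the directions, upload and download, that a tools/call declares."""
    # Revisions are dates in YYYY-MM-DD form, so they sort as strings.
    if mcp_revision < "2026-07-28":
        return set()
    capabilities = (params.get("_meta") or {}).get(CAPABILITIES) or {}
    settings = (capabilities.get("extensions") or {}).get(FILES) or {}
    # Assumption: this server knows no "revision" value of the extension.
    if "revision" in settings:
        return set()
    # A declared direction is {}, which is false in Python, so test its type.
    return {name for name in ("upload", "download") if isinstance(settings.get(name), dict)}


def capability_error(missing: set, message: str) -> dict:
    """Build the error member of a -32021 response."""
    required = {name: {} for name in sorted(missing)}
    return {
        "code": -32021,
        "message": message,
        "data": {"requiredCapabilities": {"extensions": {FILES: required}}},
    }
```

For a tool that can't work without a download, compute `{"download"} - declared_directions(params, mcp_revision)` and return the error if the result isn't empty.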

## Receive a file in a tool

In an upload, Claude calls your tool twice, and the bytes go to your storage between the two calls:

1. Claude calls the tool with the file's name, type, size, and digest
2. Your server responds with an upload target for the file
3. Anthropic's servers send the bytes to the target
4. Claude calls the tool again with the same arguments, and your server runs the tool

The JSON examples of uploads leave out `jsonrpc`, `id`, and the request's `_meta`.

### Mark the file argument

A file argument is a tool argument that takes a user's file. To mark a file argument, add `x-mcp-file` to the object schema of a top-level argument. This tool takes a folder ID and a PDF:

```json theme={null}
{
  "name": "save_to_folder",
  "description": "Save a file to a folder",
  "annotations": { "title": "Save to folder", "readOnlyHint": false, "destructiveHint": true },
  "inputSchema": {
    "type": "object",
    "properties": {
      "folderId": { "type": "string" },
      "file": {
        "type": "object",
        "description": "A PDF of up to 50 MiB.",
        "x-mcp-file": { "accept": ["application/pdf"], "maxSize": 52428800 },
        "properties": {
          "id": { "type": "string", "minLength": 1, "maxLength": 128 },
          "name": { "type": "string" },
          "mimeType": { "type": "string" },
          "size": { "type": "integer", "minimum": 0 },
          "digest": {
            "type": "object",
            "properties": {
              "algorithm": { "const": "sha-256" },
              "value": { "type": "string" }
            },
            "required": ["algorithm", "value"]
          }
        },
        "required": ["id", "mimeType", "size"]
      }
    },
    "required": ["folderId", "file"]
  }
}
```

Copy the file object's `properties` and `required` as they appear in the example. If you change them, Claude might not recognize the argument. Calls that set the argument then either don't reach your server or don't declare `upload`. These variations work, as long as `x-mcp-file` stays on the file object itself:

* **Optional file**: an `anyOf` of the file object and `{"type": "null"}`
* **Several files**: an array whose `items` is the file object
* **Digest that you verify**: `digest` added to the file object's `required`

Keep `x-mcp-file`, `allOf`, `anyOf`, and `oneOf` off the root of `inputSchema`. If the root has any of them, calls of the tool might not reach your server. Other root keywords, such as `patternProperties`, can stop file transfers.
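
If several tools take files, you can build the file object in one place so that its `properties` and `required` don't drift. This is a minimal sketch of the three variations and the root check. The function names are hypothetical, and `root_problems` assumes that the keywords named on this page are the ones to flag, although others can also stop file transfers.

```python
# Assumption: only the root keywords that this page names.
ROOT_KEYWORDS_TO_AVOID = {"x-mcp-file", "allOf", "anyOf", "oneOf", "patternProperties"}


def file_schema(description: str, accept: list, max_size: int, require_digest: bool = False) -> dict:
    """Build the file object, with digest in required if you verify it."""
    required = ["id", "mimeType", "size"] + (["digest"] if require_digest else [])
    return {
        "type": "object",
        "description": description,
        "x-mcp-file": {"accept": accept, "maxSize": max_size},
        "properties": {
            "id": {"type": "string", "minLength": 1, "maxLength": 128},
            "name": {"type": "string"},
            "mimeType": {"type": "string"},
            "size": {"type": "integer", "minimum": 0},
            "digest": {
                "type": "object",
                "properties": {"algorithm": {"const": "sha-256"}, "value": {"type": "string"}},
                "required": ["algorithm", "value"],
            },
        },
        "required": required,
    }


def optional_file(file_object: dict) -> dict:
    """Allow the argument to be a file or null."""
    return {"anyOf": [file_object, {"type": "null"}]}


def several_files(file_object: dict) -> dict:
    """Allow the argument to be an array of files."""
    return {"type": "array", "items": file_object}


def root_problems(input_schema: dict) -> list:
    """List the keywords to move off the root of inputSchema."""
    return sorted(ROOT_KEYWORDS_TO_AVOID & set(input_schema))
```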

Design the tool with these rules in mind:

* **Size and type**: state your limits in `description` as well, and check the size and type yourself. Claude can refuse a file over `maxSize` before it calls your tool, and `accept` is a hint.
* **Unknown types**: Claude takes `mimeType` from the file's name or its first bytes, and sends `application/octet-stream` for types that it doesn't know. Accept that value on the first call, and `text/plain` too if you take text files, such as JSON. Check the bytes on the second call.
* **Unverified fields**: don't assume that a field of the file argument is correct. Rely on `digest`, the SHA-256 of the bytes in base64url with no padding, only after you verify it.
* **New tool**: add the file argument to a new tool. A client without the extension can't reliably fill a file argument, so adding one to a tool that people use today can break that tool.
* **Tool list**: include the tool in every `tools/list` response to an account that you show it to, even if the request doesn't declare the extension. Then [check what each call declares](#check-what-each-call-declares).
* **Annotations**: in `annotations`, give a tool that saves a file a `title`, `readOnlyHint: false`, and `destructiveHint: true`. See [Provide tool annotations](/docs/connectors/building/review-criteria#provide-tool-annotations).
* **Validation**: check each call's arguments in your own code, with a validator that accepts `x-mcp-file`
* **Questions to the user**: don't return an input request from a tool that moves a file
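
For the `save_to_folder` tool, the size and type rules might split across the two calls as in this minimal sketch. The function names and messages are hypothetical, and the sketch assumes that a file that starts with `%PDF-` counts as a PDF for your product. A stricter product would parse the file.

```python
MAX_SIZE = 52428800  # 50 MiB, the maxSize of save_to_folder
# Claude sends application/octet-stream for types that it doesn't know.
FIRST_CALL_TYPES = {"application/pdf", "application/octet-stream"}


def first_call_refusal(file: dict):
    """Return a sentence for the user if the declared details fail, or None."""
    size = file.get("size")
    # bool is a subclass of int in Python, so rule it out.
    if not isinstance(size, int) or isinstance(size, bool) or size < 0:
        return "The file's size is missing or invalid."
    if size > MAX_SIZE:
        return "The file is larger than 50 MiB. Choose a smaller PDF."
    if file.get("mimeType") not in FIRST_CALL_TYPES:
        return "This tool takes only PDF files."
    return None


def looks_like_pdf(first_bytes: bytes) -> bool:
    """On the second call, check the stored bytes, not the declared type."""
    # Assumption: the PDF header at the start of the file is enough.
    return first_bytes.startswith(b"%PDF-")
```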

### Return an upload target

On the first call of an upload, Claude sends the file's details and no bytes:

```json theme={null}
{
  "name": "save_to_folder",
  "arguments": {
    "folderId": "fld_8c1a",
    "file": {
      "id": "file-1",
      "name": "Q3 report.pdf",
      "mimeType": "application/pdf",
      "size": 41204133,
      "digest": {
        "algorithm": "sha-256",
        "value": "uU0nuZNNPgilLlLX2n2r-sSE7-N6U4D6ZVe-_rYh2sU"
      }
    }
  }
}
```

Check that the user can write to the destination, and check the quota, the type, and the size. If you can take the file, don't run the tool yet. Respond with an upload request, which asks Claude to send the file. An upload request is a result whose `resultType` is `input_required`, with `requestState` and with upload targets under `io.modelcontextprotocol/files` in its `_meta`. List one target for each file that has a `size` above 0 and no `data`:

```json theme={null}
{
  "result": {
    "resultType": "input_required",
    "requestState": "...",
    "_meta": {
      "io.modelcontextprotocol/files": {
        "uploads": [
          {
            "fileId": "file-1",
            "url": "https://upload.example.com/u/01JD3V7K2M?sig=...",
            "headers": { "Content-Type": "application/pdf" },
            "credentials": "omit"
          }
        ]
      }
    }
  }
}
```

Return the upload request as your response to Claude's first `tools/call`, and follow these rules:

* **Refusal**: if you can't take the file, return a result with `resultType` `"complete"`, `isError: true`, and a sentence in `content` that the user can act on. Refuse a call in which two files have the same `id`, or a file has `data` that you don't accept.
* **Input requests**: leave `inputRequests` out. Claude refuses an upload request that also asks for other input.
* **Target**: set `fileId` to the file's `id`. Claude sends a `PUT` unless you set `method` to `"POST"`. If your MCP server takes the upload itself, list `Content-Type: application/octet-stream`, so that its JSON parser leaves the body alone.
* **Form uploads**: if your storage accepts only `multipart/form-data`, use a target with the extension's [`form` field](https://github.com/modelcontextprotocol/experimental-ext-file-uploads/blob/main/specification/draft/file-uploads.md#upload-request). Set `method` to `"POST"` and list no `Content-Type` header. The form's fields, instead of the URL, can carry the authorization and the staging place.
* **Lifetime**: keep the URL valid for at least 20 minutes after you return it, or 75 minutes if you return several targets. A large file can reach your storage that late.
* **Staging**: point each URL at its own randomly named place in a staging location. Make each place accept one write and enforce the declared size. Show no staged file to users until the second call succeeds.
* **Signed headers**: if the URL's signature can cover headers, have it cover `Content-Length` and a write-once condition as headers, not in the query. Use a condition that your storage enforces, such as `If-None-Match: *`. List the condition in the target's `headers`, and leave `Content-Length` out of them. Without `form`, Claude sets `Content-Length` to the file's `size`.
* **Signed headers with `boto3`**: create the client with the bucket's region and `Config(signature_version="s3v4", s3={"addressing_style": "virtual"})`. In some regions, the default signature covers neither header. Use a bucket with no dot in its name. A dot puts the URL on a host that all customers share, which Claude refuses.
* **Checksum of an empty body**: if your signed URL's query holds `x-amz-checksum-crc32=AAAAAA%3D%3D`, it names the checksum of an empty body. Create your storage's JavaScript client with `requestChecksumCalculation: "WHEN_REQUIRED"`.
* **Empty files**: return no target for a file whose `size` is 0. If your schema requires `digest` and the digest doesn't match, return a result with `isError: true`. If no file needs a target, run the tool and return its result.
* **Repeated calls**: the first call can arrive more than once. Respond with a new target and a new `requestState` each time.
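
For a tool that takes several files, these rules might come together as in this minimal sketch. `sign_url`, `issue_state`, and `run_tool` are hypothetical functions that you supply. The sketch assumes that your schema requires `digest`, that you accept no inline `data`, and that your storage enforces `If-None-Match: *`. The five extra minutes on each URL lifetime are also an assumption.

```python
import base64
import hashlib
import secrets

FILES = "io.modelcontextprotocol/files"
# The SHA-256 of zero bytes, in base64url with no padding.
EMPTY_DIGEST = base64.urlsafe_b64encode(hashlib.sha256(b"").digest()).rstrip(b"=").decode()


def refusal(text: str) -> dict:
    return {"resultType": "complete", "isError": True, "content": [{"type": "text", "text": text}]}


def answer_first_call(files: list, sign_url, issue_state, run_tool) -> dict:
    """Refuse the call, run the tool, or return an upload request."""
    ids = [file["id"] for file in files]
    if len(ids) != len(set(ids)):
        return refusal("Two files have the same ID. Send the files again.")
    if any("data" in file for file in files):
        return refusal("This tool doesn't take a file's data in the call.")
    # Assumption: the schema requires digest, so check it for empty files now.
    if any(file["size"] == 0 and file["digest"]["value"] != EMPTY_DIGEST for file in files):
        return refusal("An empty file has the wrong digest. Send the file again.")

    pending = [file for file in files if file["size"] > 0]
    if not pending:
        return run_tool()

    # Assumption: five minutes above the minimums of 20 and 75 minutes.
    url_seconds = (25 if len(pending) == 1 else 80) * 60
    uploads, places = [], {}
    for file in pending:
        # A new random place for each file, on every call.
        place = "staging/" + secrets.token_hex(16)
        places[file["id"]] = place
        headers = {"Content-Type": file["mimeType"], "If-None-Match": "*"}
        uploads.append({
            "fileId": file["id"],
            # Hypothetical: signs the size as Content-Length, plus the headers.
            "url": sign_url(place, file["size"], headers, url_seconds),
            "headers": headers,
            "credentials": "omit",
        })
    return {
        "resultType": "input_required",
        "requestState": issue_state(places),
        "_meta": {FILES: {"uploads": uploads}},
    }
```

Run your checks of the user's permissions, the quota, the type, and the size before this function.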

Before the extension adopted `input_required`, an upload request had the `resultType` `upload_required`, with `uploads` directly in the result. Claude accepts both forms.

#### Build the `requestState` value

With `requestState`, your server matches the second call to the upload request that it issued. Your server creates this string, and Claude sends it back unchanged. Build it with these properties:

* **Contents**: tie it to the tool name, the arguments, each target, and the signed-in user's ID, and record that you issued an upload request. Leave out the access token, which can change between the two calls.
* **Protection**: keep the contents in storage that all your instances share, and use a random ID that looks them up as `requestState`. If you put the contents in the string itself, seal them with authenticated encryption and a key that all your instances hold.
* **Expiry**: make it expire after about an hour, or about two hours if you return several targets. Each target has to stop working before `requestState` expires.
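
This minimal sketch shows the random-ID approach. SQLite stands in for the storage that all your instances share, so swap in your own database. The table, column, and function names are hypothetical.

```python
import json
import secrets
import sqlite3
import time


def open_store(path: str) -> sqlite3.Connection:
    # Assumption: SQLite stands in for storage that all your instances share.
    db = sqlite3.connect(path)
    db.execute(
        "CREATE TABLE IF NOT EXISTS upload_state "
        "(id TEXT PRIMARY KEY, contents TEXT NOT NULL, expires_at REAL NOT NULL)"
    )
    return db


def issue_state(db, tool: str, arguments: dict, targets: dict, user_id: str, now=None) -> str:
    """Store the contents, and return the random ID to send as requestState."""
    now = time.time() if now is None else now
    lifetime = 3600 if len(targets) == 1 else 7200  # One hour, or two for several targets
    # No access token here, because it can change between the two calls.
    contents = {
        "kind": "upload_request",
        "tool": tool,
        "arguments": arguments,
        "targets": targets,
        "user_id": user_id,
    }
    state_id = secrets.token_urlsafe(32)
    with db:  # Commits the insert
        db.execute(
            "INSERT INTO upload_state VALUES (?, ?, ?)",
            (state_id, json.dumps(contents), now + lifetime),
        )
    return state_id


def load_state(db, state_id: str, now=None):
    """Return the contents, or None if the ID is unknown or expired."""
    now = time.time() if now is None else now
    row = db.execute(
        "SELECT contents FROM upload_state WHERE id = ? AND expires_at > ?", (state_id, now)
    ).fetchone()
    return None if row is None else json.loads(row[0])
```

The string itself holds no contents, so this approach needs no encryption key.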

### Accept the bytes of an upload

After your server returns an upload request, Anthropic's servers send each file to its target at most once. Unless the target has a `form` field, the body of the request is the file, with a `Content-Type` if you listed one. With `form`, the request is `multipart/form-data`. Each request has a `Content-Length` and the headers that you listed.

* **Success**: respond with a `2xx` status only after the whole file is stored. Claude ignores the response body. Send the response uncompressed.
* **Time**: receive the file within the [limits on file transfers](#limits-on-file-transfers)
* **Failure**: any other status fails the upload. If an upload fails, your server receives no second call, so delete staged bytes after `requestState` expires.
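
If your own application takes the upload, the handler for a target without `form` might look like this minimal sketch. `store_upload` and the failure statuses are assumptions. It also assumes that staging is a directory on a file system that supports hard links, and that `place` and `declared_size` come from a target that you issued and already authorized.

```python
import os
import tempfile
from pathlib import Path

CHUNK_BYTES = 1024 * 1024


def store_upload(staging: Path, place: str, declared_size: int, content_length: int, body) -> int:
    """Store the body once, and return the HTTP status to send."""
    if content_length != declared_size:
        return 400
    fd, partial = tempfile.mkstemp(dir=staging, suffix=".part")
    try:
        with os.fdopen(fd, "wb") as out:
            remaining = declared_size
            while remaining > 0:
                chunk = body.read(min(remaining, CHUNK_BYTES))
                if not chunk:
                    return 400  # The body ended before the declared size.
                out.write(chunk)
                remaining -= len(chunk)
            out.flush()
            os.fsync(out.fileno())
        # Assumption: hard links work here. link fails if the place exists,
        # so each place takes only one write.
        os.link(partial, staging / place)
        return 201
    except FileExistsError:
        return 409
    finally:
        os.unlink(partial)
```

The file appears at its place only after every byte is on disk, so a failed upload leaves nothing there.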

### Finish the upload on the second call

The second call of an upload has the same arguments as the first and adds `requestState` to `params`. The call doesn't prove that the bytes arrived. Complete these steps in order:

1. **State**: verify that you issued `requestState`, and that it hasn't expired or been used. If a check fails, return JSON-RPC error `-32602`.
2. **Call**: compare the tool name, the arguments, and the user with what `requestState` holds. Compare the arguments as JSON values, so that member order and number spelling don't matter. If they differ, return `-32602`.
3. **Files**: if the target can still overwrite the staged file, copy the file to a place in staging that is new for each call and that the target can't write to. Use the copy from here on. For each file that you gave a target, confirm with your storage that the file arrived, and check its size. Check its bytes if the tool restricts the type, and verify its digest if your schema requires one. If a check fails, return a result with `isError: true` and don't run the tool.
4. **Repeats**: if it's unsafe to run the tool twice, mark `requestState` as used in one atomic write to storage that all your instances share. If the string holds sealed contents, don't mark the string itself, because another string can decode to the same contents. Mark a random ID that you sealed in the contents. Keep the mark until `requestState` expires. If another call used it first, return `-32602`.
5. **Result**: finalize the file that you checked, copying it out of staging. Run the tool, and return its result. If you can't finalize the file, return a result with `isError: true` and don't run the tool. Keep the staged bytes until `requestState` expires.
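
Steps 2 and 4 are easy to get slightly wrong, so this minimal sketch shows one way to do each. The function and table names are hypothetical, and SQLite stands in for the storage that all your instances share.

```python
import sqlite3


def same_json(a, b) -> bool:
    """Compare parsed JSON values, ignoring member order and number spelling."""
    # True == 1 in Python, but true and 1 are different JSON values.
    if isinstance(a, bool) or isinstance(b, bool):
        return a is b
    if isinstance(a, dict) and isinstance(b, dict):
        return a.keys() == b.keys() and all(same_json(a[key], b[key]) for key in a)
    if isinstance(a, list) and isinstance(b, list):
        return len(a) == len(b) and all(same_json(x, y) for x, y in zip(a, b))
    return a == b  # 100 and 1e2 parse to equal numbers.


def open_marks(path: str) -> sqlite3.Connection:
    # Assumption: SQLite stands in for storage that all your instances share.
    db = sqlite3.connect(path)
    db.execute("CREATE TABLE IF NOT EXISTS used_state (id TEXT PRIMARY KEY, expires_at REAL NOT NULL)")
    return db


def claim_state(db, state_id: str, expires_at: float) -> bool:
    """Mark the state as used. Return False if another call used it first."""
    with db:  # Commits the insert
        cursor = db.execute("INSERT OR IGNORE INTO used_state VALUES (?, ?)", (state_id, expires_at))
    # The primary key lets only one insert succeed, so there's no separate read to race.
    return cursor.rowcount == 1
```

Return `-32602` if either function returns `False`.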

Follow these rules as you check the files and return the result:

* **Digest**: hash the bytes yourself, or compare a SHA-256 that your storage computed. A value from the client or a weaker hash doesn't verify the file.
* **No second upload request**: don't answer the second call with another upload request
* **Secrets**: keep the upload URL and `requestState` out of results and errors
* **Time**: respond well within 60 seconds. If Claude doesn't receive your response in 60 seconds, it can tell the user that it doesn't know whether the tool ran.
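
To hash the bytes yourself, you can read the staged copy in chunks and check the size in the same pass. This is a minimal sketch with a hypothetical name, `staged_file_matches`, and it assumes that the staged copy is a local file. If hashing a large file would take too long for the 60-second limit, compare a SHA-256 that your storage computed instead.

```python
import base64
import hashlib
from pathlib import Path


def staged_file_matches(path: Path, file: dict, require_digest: bool) -> bool:
    """Check the staged copy against the file argument's size and digest."""
    # Assumption: the staged copy is a local file.
    if not path.is_file():
        return False  # The bytes never arrived.
    sha256, size = hashlib.sha256(), 0
    with path.open("rb") as stream:
        for chunk in iter(lambda: stream.read(1024 * 1024), b""):
            sha256.update(chunk)
            size += len(chunk)
    if size != file["size"]:
        return False
    if not require_digest:
        return True
    # digest.value is base64url with no padding.
    actual = base64.urlsafe_b64encode(sha256.digest()).rstrip(b"=").decode()
    digest = file.get("digest") or {}
    return digest.get("algorithm") == "sha-256" and digest.get("value") == actual
```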

### SDK support for file transfers

To receive uploads, use the low-level `Server` in the TypeScript or Python SDK. The samples were run with these versions:

* **TypeScript**: `@modelcontextprotocol/server` 2.4.0, served with `createMcpHandler`
* **Python**: `mcp` 2.3.0. Return results as dictionaries that include `resultType`, and in `tools/list` results also `ttlMs` and `cacheScope`. Put a valid `content` list in each `complete` result. Without one, the SDK can drop `isError`, and a refusal looks like a success.

In Python, if a tool returns an upload request as a dictionary, `MCPServer` in `mcp` 2.3.0 and `FastMCP` in `fastmcp` 4.0.10 turn it into an ordinary result, so Claude sends no file.

The samples advertise the extension, require sign-in, read what a call declares, and answer the first call of an upload. They leave out your other tools, empty files, and your checks of the user's permissions, the quota, the type, and the size. Define these names yourself, above the sample:

* **Tools**: `listTools`, `createTarget`, and `secondCall` (in Python, `list_tools`, `create_target`, and `second_call`). `createTarget` returns a signed URL and `requestState`.
* **Sign-in in TypeScript**: `signIn` is Express middleware. It responds with a `401` that names [your discovery metadata](/docs/connectors/building/authentication#serve-discovery-metadata) to a request whose token is missing, invalid, expired, or issued for another server. For a valid token, it sets `req.auth`, which your code reads as `ctx.http?.authInfo`.
* **Sign-in in Python**: `AUTH` is an `AuthSettings` from the SDK, with your authorization server's URL as `issuer_url` and your connector's address as `resource_server_url`. Keep `AUTH` and `TOKEN_VERIFIER` in the sample. Without them, a call with no token reaches your tool.
* **Token check in Python**: `TOKEN_VERIFIER` is an object with an async `verify_token` method. It returns `None` for a token that is invalid, expired, or issued for another server, and an `AccessToken` for a valid one. Your code reads that with `get_access_token()` from `mcp.server.auth.middleware.auth_context`.

> [tab] TypeScript
>
> ```ts theme={null}
> import { createMcpHandler, ProtocolError, Server } from "@modelcontextprotocol/server";
> import { hostHeaderValidation, originValidation } from "@modelcontextprotocol/express";
> import { toNodeHandler } from "@modelcontextprotocol/node";
> import express from "express";
>
> const FILES = "io.modelcontextprotocol/files";
> const HOSTS = ["mcp.example.com"];
>
> function checkUpload(params: any, declared: any) {
>   const { file } = params.arguments;
>   const canUpload = declared.upload instanceof Object && !Array.isArray(declared.upload);
>   if (!canUpload && file.size > 0 && file.data === undefined) {
>     throw new ProtocolError(-32021, "This app can't send files to this connector, so the tool didn't run.", {
>       requiredCapabilities: { extensions: { [FILES]: { upload: {} } } }
>     });
>   }
> }
>
> async function firstCall(params: any, ctx: any): Promise<any> {
>   const { file } = params.arguments;
>   if (file.data !== undefined) {
>     return {
>       resultType: "complete",
>       isError: true,
>       content: [{ type: "text", text: "This tool doesn't take a file's data in the call." }]
>     };
>   }
>   const { url, requestState } = await createTarget(params, ctx);
>   return {
>     resultType: "input_required",
>     requestState,
>     _meta: {
>       [FILES]: {
>         uploads: [{ fileId: file.id, url, headers: { "Content-Type": file.mimeType }, credentials: "omit" }]
>       }
>     }
>   };
> }
>
> function makeServer() {
>   const server = new Server(
>     { name: "example", version: "1.0.0" },
>     { capabilities: { tools: {}, extensions: { [FILES]: { upload: {} } } } }
>   );
>   server.setRequestHandler("tools/list", listTools);
>   server.setRequestHandler("tools/call", async (request, ctx) => {
>     const envelope = (ctx.mcpReq.envelope ?? {}) as Record<string, any>;
>     // Treat a call of an older revision as declaring neither direction.
>     const isNew = envelope["io.modelcontextprotocol/protocolVersion"] >= "2026-07-28";
>     const settings = envelope["io.modelcontextprotocol/clientCapabilities"]?.extensions?.[FILES] ?? {};
>     // This server knows no "revision".
>     const declared = !isNew || "revision" in settings ? {} : settings;
>     try {
>       checkUpload(request.params, declared);
>       const state = ctx.mcpReq.requestState();
>       return state === undefined
>         ? await firstCall(request.params, ctx)
>         : await secondCall(request.params, declared, ctx, state);
>     } catch (error) {
>       if (error instanceof ProtocolError) throw error;
>       // Log the error's type, not its text, which can hold a URL.
>       return {
>         resultType: "complete",
>         isError: true,
>         content: [{ type: "text", text: "The tool failed. It might have done part of its work." }]
>       };
>     }
>   });
>   return server;
> }
>
> const app = express();
> app.use(hostHeaderValidation(HOSTS), originValidation(HOSTS));
> app.use("/mcp", signIn);
> const handler = toNodeHandler(createMcpHandler(makeServer, { responseMode: "json" }));
> app.all("/mcp", (req, res) => handler(req, res, req.body));
> app.listen(3000);
> ```

> [tab] Python
>
> ```python theme={null}
> from mcp.server.lowlevel import Server
> from mcp.server.transport_security import TransportSecuritySettings
> from mcp.shared.exceptions import MCPError
>
> FILES = "io.modelcontextprotocol/files"
>
> def check_upload(params, declared):
>     file = params.arguments.get("file", {})
>     # The value of "upload" is {}, which is false in Python, so test its type.
>     can_upload = isinstance(declared.get("upload"), dict)
>     if not can_upload and file["size"] > 0 and "data" not in file:
>         raise MCPError(
>             -32021,
>             "This app can't send files to this connector, so the tool didn't run.",
>             {"requiredCapabilities": {"extensions": {FILES: {"upload": {}}}}},
>         )
>
> async def first_call(params, ctx):
>     file = params.arguments["file"]
>     if "data" in file:
>         return {
>             "resultType": "complete",
>             "isError": True,
>             "content": [{"type": "text", "text": "This tool doesn't take a file's data in the call."}],
>         }
>     url, request_state = await create_target(params, ctx)
>     target = {
>         "fileId": file["id"],
>         "url": url,
>         "headers": {"Content-Type": file["mimeType"]},
>         "credentials": "omit",
>     }
>     return {
>         "resultType": "input_required",
>         "requestState": request_state,
>         "_meta": {FILES: {"uploads": [target]}},
>     }
>
> async def call_tool(ctx, params):
>     # Treat a call of an older revision as declaring neither direction.
>     meta = (ctx.protocol_version >= "2026-07-28" and ctx.meta) or {}
>     caps = meta.get("io.modelcontextprotocol/clientCapabilities") or {}
>     settings = (caps.get("extensions") or {}).get(FILES) or {}
>     # This server knows no "revision" value, so a call that names one declares neither direction.
>     declared = {} if "revision" in settings else settings
>     try:
>         check_upload(params, declared)
>         if params.request_state is None:
>             return await first_call(params, ctx)
>         return await second_call(params, declared, ctx, params.request_state)
>     except MCPError:
>         raise
>     except Exception:
>         # Log the error's type, not its text, which can hold a URL.
>         return {
>             "resultType": "complete",
>             "isError": True,
>             "content": [{"type": "text", "text": "The tool failed. It might have done part of its work."}],
>         }
>
> server = Server("example", on_list_tools=list_tools, on_call_tool=call_tool)
> server.extensions[FILES] = {"upload": {}}
> app = server.streamable_http_app(
>     json_response=True,
>     transport_security=TransportSecuritySettings(allowed_hosts=["mcp.example.com"]),
>     auth=AUTH,
>     token_verifier=TOKEN_VERIFIER,
> )
> ```

In `firstCall` and `secondCall` (in Python, `first_call` and `second_call`), throw only the errors that you mean to send, such as `-32602`. The samples turn every other exception in these functions into a result with `isError: true`. In `listTools` (in Python, `list_tools`), catch exceptions yourself and throw error `-32603` with your own message. In Python, raise it with `from None`. Otherwise, an exception's text, including any URL in it, can reach Claude or your logs.
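
This minimal sketch shows that pattern for listing tools. `RpcError` is a hypothetical stand-in for your SDK's error class, so that the sketch runs on its own. `list_tools_safely`, `failing_loader`, and the URL are also hypothetical.

```python theme={null}
import traceback


class RpcError(Exception):
    """Hypothetical stand-in for the SDK's error class."""

    def __init__(self, code, message):
        super().__init__(message)
        self.code = code


def list_tools_safely(load_tools):
    """Return the tools, or raise -32603 with a fixed message."""
    try:
        return load_tools()
    except Exception as error:
        # Log the error's type only, because its text can hold a URL.
        print(f"Listing tools failed: {type(error).__name__}")
        # "from None" keeps the original exception out of printed tracebacks.
        raise RpcError(-32603, "The server couldn't list its tools.") from None


def failing_loader():
    # Hypothetical failure whose text holds a signed URL.
    raise OSError("GET https://storage.example.com/f?sig=SECRET failed")


try:
    list_tools_safely(failing_loader)
except RpcError:
    logged = traceback.format_exc()
```

The text in `logged` holds your message and not the URL. The original exception is still in the new error's `__context__`, so check whether your error tracker records that attribute.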

In TypeScript, don't run a body parser on `/mcp` unless your server needs one for [lazy authentication](/docs/connectors/building/lazy-authentication#answer-a-protected-call-with-401-before-the-mcp-sdk-runs). Also don't use `createMcpExpressApp()`, which adds `express.json()`. By default, that parser refuses a call over 100 KiB, and Express can log a call that the parser can't read, including its `requestState`. If you need lazy authentication, use `express.json({ limit: "4mb" })` and an Express error handler that doesn't log the request.

To confirm that your library sends the upload request's `resultType`, `requestState`, and targets, [test your server with curl](#test-your-server-with-curl).

## Return a file from a tool

In a download, your tool's result gives the file's URL, and Anthropic's servers fetch the file from there. The JSON example in this section leaves out `jsonrpc` and `id`.

### List the file in the result

Add a download target for each file to the result's `_meta`, and describe the file in `content`. If the result has `structuredContent`, describe the file in that field too. This result returns one CSV file:

```json theme={null}
{
  "result": {
    "resultType": "complete",
    "content": [{ "type": "text", "text": "Offering q3-orders.csv for download." }],
    "_meta": {
      "io.modelcontextprotocol/files": {
        "downloads": [
          {
            "name": "q3-orders.csv",
            "mimeType": "text/csv",
            "size": 20971520,
            "digest": {
              "algorithm": "sha-256",
              "value": "Oc8Nw8lkNGMsrnY87ttPsxM_LQMU2sEeeLbd6zmwGmI"
            },
            "url": "https://download.example.com/d/01JD3V9P4Q?sig=...",
            "credentials": "omit"
          }
        ]
      }
    }
  }
}
```
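
One way to build a result of this shape is to read the file once and compute its `size` and `digest` together. In this sketch, `download_result`, its parameters, and the 1 MiB chunk size are assumptions. It expects that you already have a signed `url` from your storage.

```python theme={null}
import base64
import hashlib

FILES = "io.modelcontextprotocol/files"


def download_result(name, mime_type, stream, url):
    """Hypothetical helper: build a tool result that offers one file."""
    sha256 = hashlib.sha256()
    size = 0
    # Read in 1 MiB chunks (an arbitrary size), so a large file isn't held in memory.
    for chunk in iter(lambda: stream.read(1024 * 1024), b""):
        sha256.update(chunk)
        size += len(chunk)
    # Encode the raw digest as base64url, and drop the "=" padding.
    value = base64.urlsafe_b64encode(sha256.digest()).rstrip(b"=").decode("ascii")
    target = {
        "name": name,
        "mimeType": mime_type,
        "size": size,
        "digest": {"algorithm": "sha-256", "value": value},
        "url": url,
        "credentials": "omit",
    }
    return {
        "resultType": "complete",
        # Describe the file by name only. The URL stays in the target.
        "content": [{"type": "text", "text": f"Offering {name} for download."}],
        "_meta": {FILES: {"downloads": [target]}},
    }
```

Pass a stream opened in binary mode, such as `open(path, "rb")`, so that `size` counts bytes.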

Write each target with these rules in mind:

* **URL**: give the address that responds with the file itself. If your API redirects to storage, have your server request the file without following the redirect, because following it can use up a single-use URL. Then give the storage address from the `Location` header, which has to be on an approved host.
* **Permission**: before you create the URL, check that the user can read the file
* **Size and type**: state the exact `size` and the real `mimeType`
* **Digest**: state the SHA-256 of the whole file if you have it, in base64url with no padding. The download fails if the bytes don't match `size` or `digest`.
* **Name**: give a file name with an extension and no folders. Claude can shorten or change the name.
* **Ready files**: list a file only after it's ready to fetch, and don't change the file while its URL is valid
* **Lifetime**: keep the URL valid for about an hour, and let it serve more than one `GET` if your storage can
* **No copies**: outside the target, don't repeat the URL, its query string, a long value from the query string, a token from its path, or a header's value. Don't add any other signed link to your storage either. A copy can cause Claude to leave the file out or replace the result with an error.
* **When to return a file**: return a target from a tool that is meant to hand over a file, such as an export, in a result without `isError: true`. Make the tool safe to repeat.
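
The **URL** rule can be sketched with the standard library, assuming an API that takes a bearer token and answers with a redirect to storage. `storage_url`, its parameters, and the 10-second timeout are hypothetical.

```python theme={null}
import urllib.error
import urllib.request
from urllib.parse import urljoin, urlsplit


class NoRedirect(urllib.request.HTTPRedirectHandler):
    def redirect_request(self, req, fp, code, msg, headers, newurl):
        # Returning None makes urllib raise HTTPError instead of following the redirect.
        return None


OPENER = urllib.request.build_opener(NoRedirect)


def storage_url(api_url, token, approved_hosts):
    """Hypothetical helper: return the redirect's address without fetching it."""
    # Assumption: the API takes a bearer token.
    request = urllib.request.Request(api_url, headers={"Authorization": f"Bearer {token}"})
    try:
        OPENER.open(request, timeout=10).close()
    except urllib.error.HTTPError as response:
        status, location = response.code, response.headers.get("Location")
        response.close()
    else:
        raise RuntimeError("The API responded without a redirect.")
    if status not in (301, 302, 303, 307, 308) or not location:
        raise RuntimeError(f"The API responded with status {status}.")
    # A Location value can be relative, so resolve it against the API's address.
    url = urljoin(api_url, location)
    if urlsplit(url).hostname not in approved_hosts:
        raise RuntimeError("The storage host isn't approved.")
    return url
```

The error messages leave out the URL, so that it doesn't reach a result or a log.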

### Serve the download

Claude can fetch a whole file in one request. If the target's `credentials` is `"omit"`, Claude can also fetch the file in parts, or resume where an earlier request stopped. Set up your storage to answer these requests:

* **`GET` for a whole file**: respond with status `200` and the whole file
* **`GET` with a `Range` header**: respond with status `206`, the bytes that the header asks for, and a `Content-Range` header. If your storage can't serve parts, respond with `200` and the whole file. In that case, Claude can't fetch a file that is too large for one request.
* **`ETag`**: send the same strong `ETag` in each response if you can. Without it, Claude might not finish a large download.
* **Encoding**: send the file uncompressed

A redirect or any other status fails the download.
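
If you serve downloads from your own code, the response logic might look like this sketch. `serve_download` is hypothetical and holds the file in memory. It handles only a single range of the form `bytes=START-END` or `bytes=START-`, and it assumes that a hash of the content is an acceptable strong `ETag`.

```python theme={null}
import hashlib
import re


def serve_download(data, range_header=""):
    """Hypothetical helper: return (status, headers, body) for a GET."""
    size = len(data)
    # A strong ETag is quoted and has no W/ prefix. The same bytes give the same value.
    headers = {"ETag": f'"{hashlib.sha256(data).hexdigest()}"', "Accept-Ranges": "bytes"}
    status, body = 200, data
    match = re.fullmatch(r"bytes=(\d+)-(\d*)", range_header)
    if match:
        start = int(match[1])
        # The end is inclusive. Clamp it to the last byte of the file.
        end = min(int(match[2]), size - 1) if match[2] else size - 1
        if start <= end:
            status, body = 206, data[start : end + 1]
            headers["Content-Range"] = f"bytes {start}-{end}/{size}"
    headers["Content-Length"] = str(len(body))
    return status, headers, body
```

For a range that it can't serve, the sketch responds with `200` and the whole file, because any status other than `200` or `206` fails the download. If a proxy or framework sits in front of this code, turn off its compression for these responses.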

## Limits on file transfers

Keep each transfer within these limits:

| What is limited | Limit | If you exceed the limit |
| - | - | - |
| Files in one call of an upload | 10. Claude Code sends up to 8. | A call with more files doesn't reach your server |
| Files in one download result | 10 | Claude leaves out the rest |
| Time to respond to each call, including both calls of an upload | 60 seconds | Claude can tell the user that it doesn't know whether the tool ran |
| Time for both calls of an upload and all their files, in a Claude chat | About 200 seconds | The upload fails, or Claude can tell the user that it doesn't know whether the tool ran |
| Response that finishes an upload, asks Claude to send a file, or returns a file | Under 1,000,000 bytes, with room to spare. The bytes at a target don't count. | Claude can refuse the response |
| Time to receive an upload and respond | 80 seconds, or 30 seconds plus 1 second for each 4 MiB, whichever is longer | The upload fails |
| Time to respond after an upload's last byte | 60 seconds, which also count toward the time to receive the upload | The upload fails |
| Pause in reading an upload | 30 seconds | The upload fails |
| Time to start responding to a `GET` | 30 seconds | The download fails |
| Time to send the body of a `GET` response | 30 seconds plus 1 second for each 256 KiB, with at least 1.875 MiB in any 30 seconds | The download fails |
| Total time of one `GET` | 290 seconds | The download fails |
| Target URL | 8,192 bytes | Claude refuses the upload request, or leaves the file out of a download |
| Target headers | 16 headers, with names up to 128 bytes and values up to 4,096 bytes | Claude refuses the upload request, or leaves the file out of a download |
| Form of an upload target | 32 fields. Names up to 128 bytes, values up to 8,192 bytes, and 65,536 bytes in all. | Claude refuses the upload request |
| `requestState` | Keep it under 32,000 ASCII characters | Claude can refuse the upload request |
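
The two time limits that depend on file size can be estimated as in this sketch. The function names are hypothetical. The sketch assumes that a partial 4 MiB or 256 KiB adds no time, and that the time before your storage starts responding counts toward the 290 seconds.

```python theme={null}
KIB = 1024
MIB = 1024 * KIB


def upload_seconds(size):
    """Hypothetical helper: time to receive an upload of `size` bytes and respond."""
    # Assumption: round down, which gives the more cautious estimate.
    return max(80, 30 + size // (4 * MIB))


def get_body_seconds(size, start_seconds=0):
    """Hypothetical helper: time to send a GET body of `size` bytes."""
    # Assumption: the time to start responding comes out of the 290-second total.
    return min(30 + size // (256 * KIB), 290 - start_seconds)


print(upload_seconds(41_204_133))  # 80
print(upload_seconds(400 * MIB))  # 130
print(get_body_seconds(20 * MIB))  # 110
```

The upload limit grows past 80 seconds only above 200 MiB. The limit on a `GET` body reaches 290 seconds at 65 MiB, so a larger file gets no more time in one request. The minimum of 1.875 MiB in any 30 seconds is an average of 64 KiB per second.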

Send each result with HTTP status `200`. With any other status, Claude might read the result as an error, or might not read it at all.
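
To catch an oversized target before you send it, you could check it against the size limits in the table. `limit_problems` is a hypothetical helper. It assumes that byte limits count UTF-8 bytes, and it doesn't check form fields.

```python theme={null}
def limit_problems(target, request_state=""):
    """Hypothetical helper: list the limits that a target or requestState breaks."""
    problems = []
    # Assumption: byte limits count UTF-8 bytes, not characters.
    if len(target["url"].encode()) > 8192:
        problems.append("URL is over 8,192 bytes")
    headers = target.get("headers", {})
    if len(headers) > 16:
        problems.append("more than 16 headers")
    if any(len(name.encode()) > 128 for name in headers):
        problems.append("a header name is over 128 bytes")
    if any(len(value.encode()) > 4096 for value in headers.values()):
        problems.append("a header value is over 4,096 bytes")
    if len(request_state) >= 32_000 or not request_state.isascii():
        problems.append("requestState isn't under 32,000 ASCII characters")
    return problems
```

The messages name the limit and not the value, so they are safe to log.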

## Test file transfers

Test your server on its own first, and then test it in Claude Code.

### Test your server with curl

In your terminal, send the first call of an upload to your own address, with your own token, tool, and arguments. The tool's name appears both in the `Mcp-Name` header and in `params`, so change it in both places. Set `size` to the size in bytes of a file that you have, and add `digest` if your schema requires it:

```bash theme={null}
curl --include 'https://mcp.example.com/mcp' \
  --header 'Authorization: Bearer TOKEN' \
  --header 'Content-Type: application/json' \
  --header 'Accept: application/json, text/event-stream' \
  --header 'MCP-Protocol-Version: 2026-07-28' \
  --header 'Mcp-Method: tools/call' \
  --header 'Mcp-Name: save_to_folder' \
  --data '{"jsonrpc": "2.0", "id": 1, "method": "tools/call", "params": {
    "name": "save_to_folder",
    "arguments": {"folderId": "fld_8c1a", "file": {
      "id": "file-1", "name": "Q3 report.pdf",
      "mimeType": "application/pdf", "size": 41204133}},
    "_meta": {
      "io.modelcontextprotocol/protocolVersion": "2026-07-28",
      "io.modelcontextprotocol/clientInfo": {"name": "test", "version": "1"},
      "io.modelcontextprotocol/clientCapabilities": {"extensions": {
        "io.modelcontextprotocol/files": {"upload": {}, "download": {}}}}}}}'
```

Your server responds with an [upload request](#return-an-upload-target). Next, test the rest of the upload:

1. From a machine outside your network, send the file to the target's URL. Replace `FILE` and `URL`, and use your target's method and headers:

   ```bash theme={null}
   curl --http1.1 --ipv4 --request PUT --data-binary @FILE \
     --header 'Content-Type: application/pdf' --header 'Expect:' --max-time 80 \
     --output /dev/null --write-out '%{http_code}\n' 'URL'
   ```

   The command prints your storage's status, such as `200`. If the target lists no `Content-Type`, write `--header 'Content-Type:'`, so that curl doesn't add its own. For a file over 200 MiB, raise `--max-time` to 30 seconds plus 1 second for each 4 MiB.
2. Send the first call again, with `"id": 1` changed to `"id": 2`. Add `"requestState": "..."` beside `"name"`, with the value that your server returned. The tool runs, and your server responds with its result.
3. Check that your server refuses these calls without running the tool. Start each check with a new first call:
   * **A changed argument, another user's token, or one changed letter of `requestState` (in the middle, or 10 places from either end)**: your server responds with `-32602`
   * **No token, or a made-up token**: your server responds with `401`
   * **No upload, or bytes of another size**: your server responds with `isError: true`
   * **No `upload` in the first call's declaration**: your server responds with `-32021`
   * **A repeat of a second call that succeeded**: if it's unsafe to run the tool twice, your server responds with `-32602`
   * **Two copies of a second call, sent at once**: if it's unsafe to run the tool twice, your server runs it once, and responds to the other copy with `-32602` or `isError: true`
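
The bodies for these checks can be generated rather than edited by hand. In this sketch, `second_call_body` and `tampered_states` are hypothetical, and "10 places from either end" is read as leaving 10 characters between the changed letter and that end.

```python theme={null}
import copy


def second_call_body(first_call_body, request_state):
    """Hypothetical helper: copy the first call, with a new id and requestState."""
    body = copy.deepcopy(first_call_body)
    body["id"] = first_call_body["id"] + 1
    body["params"]["requestState"] = request_state
    return body


def tampered_states(state):
    """Hypothetical helper: return copies of state that each differ in one character."""
    if len(state) < 23:
        raise ValueError("The state is too short for three separate positions.")
    # Assumption: leave 10 characters between the change and each end.
    positions = (10, len(state) // 2, len(state) - 11)
    return [
        # Pick a letter that differs from the one already at this position.
        state[:i] + ("B" if state[i] == "A" else "A") + state[i + 1 :]
        for i in positions
    ]
```

Use one tampered value for each new first call, and pass the body to curl's `--data` as JSON.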

For a download, call your tool in the same way. Use a file of at least 300 bytes whose content doesn't repeat, so that bytes from the wrong offset are easy to spot. Then fetch the target's URL with `curl`, once whole and once with `--range 100-199`. If the URL is single-use, get a new one for the second fetch. If your storage serves parts, it responds to the first fetch with `200`, and to the second with `206` and the file's bytes 100 to 199.
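
To compare the two fetches with the target, you could save each body with curl's `--output` and check the bytes as in this sketch. `download_problems` and its parameters are hypothetical.

```python theme={null}
import base64
import hashlib


def download_problems(target, whole, part_status, part):
    """Hypothetical helper: compare a whole fetch and a 100-199 fetch with the target."""
    problems = []
    if len(whole) != target["size"]:
        problems.append("the size doesn't match")
    if "digest" in target:
        # Encode the SHA-256 the same way as the target: base64url with no padding.
        value = base64.urlsafe_b64encode(hashlib.sha256(whole).digest()).rstrip(b"=")
        if value.decode("ascii") != target["digest"]["value"]:
            problems.append("the digest doesn't match")
    # Storage that serves parts sends 100 bytes. Other storage sends the whole file.
    expected = {206: whole[100:200], 200: whole}.get(part_status)
    if expected is None:
        problems.append(f"status {part_status} fails the download")
    elif part != expected:
        problems.append("the second fetch has the wrong bytes")
    return problems
```

An empty list means that both fetches agree with the target.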

### Test in Claude Code

To test with Claude, you need a published directory listing with [approved hosts](#request-approval-for-your-hosts). To get a listing, [submit your connector](/docs/connectors/building/submission). Use the connector as added from that listing, and an [account that has file transfers](#requirements-for-file-transfers).

By default, everyone who uses your connector can see a new tool once you deploy it. To test the tool before other people see it, include it in `tools/list` responses only for your test accounts. Set `cacheScope` to `"private"` in all your `tools/list` responses.
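
A minimal sketch of that filter follows. The account IDs, the tool name, and `tools_list_result` are hypothetical.

```python theme={null}
# Hypothetical values: replace them with your own account IDs and tool names.
TEST_ACCOUNTS = {"acct_test_1"}
UNRELEASED_TOOLS = {"save_to_folder"}


def tools_list_result(tools, account_id):
    """Hypothetical helper: hide unreleased tools from accounts that aren't testing."""
    if account_id not in TEST_ACCOUNTS:
        tools = [tool for tool in tools if tool["name"] not in UNRELEASED_TOOLS]
    # Every account gets "private", not only the test accounts.
    return {"resultType": "complete", "tools": tools, "ttlMs": 60000, "cacheScope": "private"}
```

Hiding a tool from the list doesn't stop a call to it, so consider checking the account again when the tool is called.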

Claude can cache an account's `tools/list` response for up to about six hours, so add each test account before it connects to your connector. If an account connected first, the new tool can take that long to appear.

To run the test, follow these steps:

1. In [your connectors](https://claude.ai/customize/connectors/yours), remove the connector if you added it by URL, and [add it from the directory](/docs/connectors/directory)
2. Remove or disable every other entry for your server in Claude Code, such as one from a plugin or an administrator, because Claude Code uses such an entry in place of the connector. To find or turn off an entry, run `/mcp` at the Claude Code prompt, which lists a replaced connector as hidden. To remove an entry that you added, run `claude mcp remove` with its name in your terminal.
3. If Anthropic gave you a Claude Code version to test with, [install that version](https://code.claude.com/docs/en/setup#install-a-specific-version), [turn off auto-updates](https://code.claude.com/docs/en/setup#disable-auto-updates), and start it in your terminal. Otherwise, start the newest version from the [`latest` release channel](https://code.claude.com/docs/en/setup#configure-release-channel). Sign in with the Claude account that you added the connector to, with no API key set. Then quit, and start an interactive session in a new terminal, not in plan mode or Don't Ask mode.
4. At the Claude Code prompt, ask Claude to send your tool a test file from the folder where you started Claude Code, or to get a file from your tool
5. Approve the tool call and the transfer when Claude asks

After an upload, the file is in your product. After a download, your storage has served a `GET` for the file.

## Troubleshoot file transfers

Read the tool result in Claude Code first, because it can say why a transfer failed. Your server isn't told when Claude refuses its response. If the result gives no reason, check which requests reached your server and your storage, and find that symptom in this list:

* **No file moves, and Claude shows no error**: check the [requirements](#requirements-for-file-transfers) and each step of the [test in Claude Code](#test-in-claude-code). Then check for these causes:
  * In the last day, your server responded to `server/discover` with [an error that stops file transfers](#advertise-the-extension). Wait a day, and start a new session.
  * `DISABLE_TELEMETRY`, `DO_NOT_TRACK`, or `CLAUDE_CODE_DISABLE_NONESSENTIAL_TRAFFIC` is set. Claude Code doesn't transfer files in that session, so unset all of them.
  * You run Claude Code in print mode (`claude -p`). Start an interactive session instead.
  * You're signed in to another organization. Run `/status` at the Claude Code prompt, and sign in with the account that you added the connector to.
* **Your server receives no call**: check the server's address against your listing, and the tool's schema against the [file argument](#mark-the-file-argument)
* **Your Python server responds with `500`, and its log says "Task group is not initialized"**: you mounted `app` in another app. Serve it as its own process.
* **Your server responds with `421`, or with `403` and `Invalid Host`**: list your host name in `allowed_hosts` (Python) or `hostHeaderValidation` (TypeScript)
* **Your server refuses a browser-based client with `403` and `Invalid Origin`**: list the client's origin in `allowed_origins` (Python) or its host name in `originValidation` (TypeScript)
* **The result includes "has not approved this connector's current address"**: you added or changed a server URL on your listing after Anthropic approved your hosts. [Request approval again](#request-approval-for-your-hosts).
* **Your server receives the first call, and your storage receives no upload**: check the URL's host against the [requirements](#requirements-for-file-transfers), an `include` target against [its rules](#targets-with-include-credentials), and your server's response against the [upload request](#return-an-upload-target)
* **Your storage receives an upload, and your server receives no second call**: check how your storage [responds to the upload](#accept-the-bytes-of-an-upload), such as with a redirect, too late, or before it had the whole file
* **Your server returns a download target, and your storage receives no `GET`**: check the URL's host against the [requirements](#requirements-for-file-transfers), and check that Claude Code isn't in plan mode. Compare the target with the [rules for targets](#urls-headers-and-fields-of-a-target), and an `include` target with [its rules](#targets-with-include-credentials).
* **An error replaces your tool's result**: look for a copy of the download URL outside its target, a header name listed twice, or a response over its [limit](#limits-on-file-transfers)
* **Your storage receives a `GET`, and the download fails**: compare the status, size, digest, and `ETag` that your storage sends with [what Claude expects](#serve-the-download)
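
When an error replaces your tool's result, a check like this sketch can help you find the cause. `result_problems` is hypothetical. This page gives no exact length for a long value, so choose `min_length` yourself. Claude's own check can differ.

```python theme={null}
import copy
import json
from urllib.parse import parse_qsl, urlsplit

FILES = "io.modelcontextprotocol/files"


def result_problems(result, min_length):
    """Hypothetical helper: look for copies, repeated header names, and oversize results."""
    problems = []
    if len(json.dumps(result).encode()) >= 1_000_000:
        problems.append("the result is 1,000,000 bytes or more")
    # Remove the targets, so that only the text outside them is searched.
    outside = copy.deepcopy(result)
    targets = outside.get("_meta", {}).get(FILES, {}).pop("downloads", [])
    text = json.dumps(outside, ensure_ascii=False)
    for target in targets:
        parts = urlsplit(target["url"])
        headers = target.get("headers", {})
        values = [value for _, value in parse_qsl(parts.query)]
        # The file's name is expected in the description, so skip that path segment.
        values += [seg for seg in parts.path.split("/") if seg != target["name"]]
        candidates = [target["url"], parts.query, *headers.values()]
        candidates += [value for value in values if len(value) >= min_length]
        if any(candidate and candidate in text for candidate in candidates):
            problems.append(f"{target['name']}: part of the target is copied")
        # Header names are case-insensitive, so compare them in lowercase.
        if len({name.lower() for name in headers}) < len(headers):
            problems.append(f"{target['name']}: a header name is listed twice")
    return problems
```

The sketch can report a harmless match, such as a long folder name in the URL's path that also appears in `content`.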

## Next steps

* [File Uploads and Downloads extension](https://github.com/modelcontextprotocol/experimental-ext-file-uploads/blob/main/specification/draft/file-uploads.md): read the complete rules for servers
* [Connector pre-submission checklist](/docs/connectors/building/review-criteria): check your tools before you submit your connector
* [Troubleshoot your connector](/docs/connectors/building/troubleshooting): fix connection and sign-in failures