# Build an MCP server for Claude
Source: https://claude.com/docs/connectors/building/index

Build a remote MCP server that people use as a connector in Claude: where it runs, authentication, what it exposes, size and timeout limits, and distribution.

An MCP server gives Claude access to your product or data, and people who use Claude see it as a connector. It's the piece of your [plugin](/docs/build/overview) that reaches your product: the plugin's `.mcp.json` points at the server you build and host, and any skills you include teach Claude how to use it. Claude connects to your server from claude.ai, Claude Desktop, Claude mobile, Cowork, and Claude Code, and the same connector infrastructure backs all of them.

This page is for developers building a remote MCP server for other people to use in Claude. It covers the decisions you make as you build, in the order you meet them, and what Claude's MCP client supports for each one.

> [!NOTE]
>
> * If you're new to the protocol itself, see [Model Context Protocol (MCP)](/docs/connectors/building/mcp) for a short orientation
> * If you want to build a minimal server first and watch Claude call it, see [Build your first MCP server for Claude](/docs/connectors/building/quickstart)
> * If you're not sure your plugin needs an MCP server, see [Decide what to include in your plugin](/docs/connectors/building/what-to-build)

## Plan your server

Claude implements a subset of the MCP specification, with its own callback URL and its own size and timeout limits.

> [!TIP]
>
> To build with Claude's help, install the official [`mcp-server-dev` plugin](https://github.com/anthropics/claude-plugins-official/tree/main/plugins/mcp-server-dev) in Claude Code. It walks you through building, testing, and packaging an MCP server interactively, using these docs as its reference.

### Choose where the server runs

A remote server runs on infrastructure you host and is reachable over the internet. Every Claude app can connect to it, and it's the recommended kind of server for a directory listing.

A local server runs on the user's computer. To package one for the Claude desktop app, see [Build a desktop extension with MCPB](/docs/connectors/building/mcpb).

A transport is how Claude and your server exchange MCP messages. Use [Streamable HTTP](https://modelcontextprotocol.io/specification/latest/basic/transports/streamable-http), which the MCP specification defines for remote servers. Claude also supports the legacy [HTTP+SSE transport](https://modelcontextprotocol.io/specification/2024-11-05/basic/transports#http-with-sse), which is being deprecated in favor of Streamable HTTP.
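To make the transport concrete, here is a minimal sketch of a Streamable HTTP endpoint, assuming the 2025-06-18 revision of the specification and using only the Python standard library. The `/mcp` path, the port, the server name, and the function names are hypothetical. It leaves out TLS, authentication, `Origin` validation, sessions, and streamed responses, so treat it as an illustration and use an SDK for a real server.

```python
import json
from http.server import BaseHTTPRequestHandler, HTTPServer

PROTOCOL_VERSION = "2025-06-18"  # Assumption: the revision this sketch targets


def handle_message(message):
    """Map one JSON-RPC message to an (HTTP status, JSON body or None) pair."""
    if "id" not in message or "method" not in message:
        # Notifications and responses are acknowledged with 202 and no body.
        return 202, None
    reply = {"jsonrpc": "2.0", "id": message["id"]}
    if message["method"] == "initialize":
        reply["result"] = {
            "protocolVersion": PROTOCOL_VERSION,
            "capabilities": {"tools": {}},
            "serverInfo": {"name": "example-server", "version": "0.1.0"},  # Hypothetical
        }
    elif message["method"] == "tools/list":
        reply["result"] = {"tools": []}  # No tools registered yet
    else:
        reply["error"] = {"code": -32601, "message": "Method not found"}
    return 200, reply


class McpHandler(BaseHTTPRequestHandler):
    def do_POST(self):
        if self.path != "/mcp":  # Hypothetical endpoint path
            self.send_error(404)
            return
        length = int(self.headers.get("Content-Length", 0))
        status, body = handle_message(json.loads(self.rfile.read(length)))
        payload = b"" if body is None else json.dumps(body).encode()
        self.send_response(status)
        if body is not None:
            self.send_header("Content-Type", "application/json")
        self.send_header("Content-Length", str(len(payload)))
        self.end_headers()
        self.wfile.write(payload)

    def do_GET(self):
        # This sketch offers no server-initiated stream, so it rejects GET.
        self.send_error(405)


def serve(port=8000):
    """Listen on the loopback interface until interrupted."""
    HTTPServer(("127.0.0.1", port), McpHandler).serve_forever()
```

Call `serve()` to try it locally. Keeping `handle_message` separate from the HTTP handler lets you unit test the protocol logic without opening a socket.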

### Choose how users authenticate

Decide on authentication before you write tool code. Claude's OAuth client differs from the generic MCP specification in a few places.

Your server can authenticate Claude's requests with OAuth 2.0, where each user signs in with their own account; with a static credential that Claude sends as a request header on every call; or not at all. [Supported authentication types](/docs/connectors/building/authentication#supported-authentication-types) lists each type and notes which ones require you to contact Anthropic.
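For the static credential option, the server-side check can be small. This is a sketch, assuming the credential arrives in a header named `X-API-Key`. That header name and the function name are hypothetical, so use whichever header you configure for your connector.

```python
import hmac

CREDENTIAL_HEADER = "X-API-Key"  # Hypothetical header name


def is_authorized(headers, expected_secret):
    """Return True when the request carries the expected static credential."""
    if not expected_secret:
        # Fail closed if the secret was never configured.
        return False
    # HTTP header names are case-insensitive, so normalize before the lookup.
    normalized = {name.lower(): value for name, value in headers.items()}
    supplied = normalized.get(CREDENTIAL_HEADER.lower(), "")
    # compare_digest avoids the early exit of == that can leak timing information.
    return hmac.compare_digest(supplied.encode(), expected_secret.encode())
```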

If you use OAuth, check these parts of your setup against Claude's client:

* **Specification version**: Claude follows the [2025-03-26](https://modelcontextprotocol.io/specification/2025-03-26/basic/authorization), [2025-06-18](https://modelcontextprotocol.io/specification/2025-06-18/basic/authorization), and [2025-11-25](https://modelcontextprotocol.io/specification/2025-11-25/basic/authorization) authorization specifications
* **Client registration**: Claude can register itself with your authorization server through Dynamic Client Registration (DCR). If your server doesn't support DCR, [Register Claude as an OAuth client](/docs/connectors/building/authentication#register-claude-as-an-oauth-client) lists the other ways to give Claude a client identity
* **Redirect URI**: allow `https://claude.ai/api/mcp/auth_callback` for the hosted surfaces and a loopback redirect for Claude Code, as [Callback URLs](/docs/connectors/building/authentication#callback-urls) describes
* **Token refresh**: Claude refreshes access tokens when they expire. [Token refresh](/docs/connectors/building/authentication#token-refresh) has the requirements for your token endpoint
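The redirect URI check can be sketched as an exact match for the hosted callback plus a port-agnostic match for loopback addresses, following the native app pattern in RFC 8252. The hosted URL comes from the list above. The loopback hostnames, the `/callback` path, and the function name are assumptions, so confirm the values against the Callback URLs page.

```python
from urllib.parse import urlsplit

HOSTED_CALLBACK = "https://claude.ai/api/mcp/auth_callback"
LOOPBACK_HOSTS = {"localhost", "127.0.0.1"}  # Assumption: accepted loopback hosts
LOOPBACK_PATH = "/callback"  # Assumption: path of the loopback redirect


def is_allowed_redirect(uri):
    """Return True for the hosted callback or a loopback redirect on any port."""
    if uri == HOSTED_CALLBACK:
        return True
    try:
        parts = urlsplit(uri)
        _ = parts.port  # Raises ValueError if the port is malformed
    except ValueError:
        return False
    return (
        parts.scheme == "http"
        and parts.hostname in LOOPBACK_HOSTS
        and parts.username is None
        and parts.path == LOOPBACK_PATH
        and not parts.query
        and not parts.fragment
    )
```

Parsing the URI, rather than matching a string prefix, rejects lookalikes such as `http://localhost.example.com/callback`.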

If you need one of these related flows, follow its page:

* **[Lazy authentication](/docs/connectors/building/lazy-authentication)**: if some of your tools work without the user's account, people can use those right away and sign in only when Claude reaches a tool that needs it
* **[Enterprise Managed Auth](/docs/connectors/building/enterprise-managed-auth)**: support auto-connect, so an organization can connect its users without a consent screen
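One way to picture lazy authentication is a gate that runs before each message is dispatched. This sketch assumes a server that exposes only tools and answers an unauthenticated call to a protected tool with a `401` and an RFC 9728 `resource_metadata` hint. The tool name, the URL, and the function name are hypothetical, and the Lazy authentication page is the authority on the response Claude expects.

```python
PUBLIC_TOOLS = {"search_docs"}  # Hypothetical tool that needs no account
# Hypothetical location of the protected resource metadata document
RESOURCE_METADATA_URL = "https://mcp.example.com/.well-known/oauth-protected-resource"


def auth_challenge(message, token_is_valid):
    """Return None to proceed, or an (HTTP status, headers) challenge."""
    if message.get("method") != "tools/call":
        # Assumption: discovery calls such as tools/list stay open.
        return None
    tool_name = message.get("params", {}).get("name")
    if tool_name in PUBLIC_TOOLS or token_is_valid:
        return None
    # Assumption: a 401 challenge is what prompts the user to sign in.
    header = f'Bearer resource_metadata="{RESOURCE_METADATA_URL}"'
    return 401, {"WWW-Authenticate": header}
```

Listing the public tools, rather than the protected ones, means a newly added tool requires sign-in by default.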

### Decide what the server exposes

Your server can expose these MCP features and content types to Claude:

* [Tools](https://modelcontextprotocol.io/specification/latest/server/tools), [prompts](https://modelcontextprotocol.io/specification/latest/server/prompts), and [resources](https://modelcontextprotocol.io/specification/latest/server/resources)
* [Text](https://modelcontextprotocol.io/specification/latest/schema#textcontent) and [image-based](https://modelcontextprotocol.io/specification/latest/server/tools#image-content) tool results
* [Text](https://modelcontextprotocol.io/specification/latest/schema#textresourcecontents) and [binary](https://modelcontextprotocol.io/specification/latest/schema#blobresourcecontents) resources
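The content types above map to small JSON shapes in the MCP schema, with binary data encoded as base64. This sketch builds each shape by hand to show the fields. The helper names are hypothetical, and the SDKs provide their own types for the same purpose.

```python
import base64


def _b64(data):
    """Encode raw bytes as the base64 string the schema expects."""
    return base64.b64encode(data).decode("ascii")


# Hypothetical helper: a tools/call result with a text block and an image block
def tool_result(text, png_bytes):
    return {
        "content": [
            {"type": "text", "text": text},
            {"type": "image", "data": _b64(png_bytes), "mimeType": "image/png"},
        ]
    }


# Hypothetical helper: one entry of a resources/read result
def resource_contents(uri, mime_type, payload):
    entry = {"uri": uri, "mimeType": mime_type}
    if isinstance(payload, bytes):
        entry["blob"] = _b64(payload)  # Binary resource
    else:
        entry["text"] = payload  # Text resource
    return entry
```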

On specification version 2026-07-28, your server can also ask the person for input during a tool call, with a form or a link. See [Ask the user for input with MCP elicitation](/docs/connectors/building/elicitation) for where Claude shows these requests, the specification version to target, and the limits.

Claude doesn't yet support these MCP features, so don't make your server depend on them:

* Resource subscriptions
* Sampling
* Advanced or draft capabilities, apart from [Skills over MCP](/docs/connectors/building/skills) and [file transfers](/docs/connectors/building/files)
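If the same server also serves clients that do support these features, one approach is to advertise only what Claude can use and check the client's declared capabilities before relying on anything optional. This sketch assumes capabilities are exchanged in the `initialize` handshake, as in the 2025 specification revisions. The function name and strategy labels are hypothetical.

```python
# No "subscribe" flag under resources, so subscriptions aren't advertised.
SERVER_CAPABILITIES = {"tools": {}, "prompts": {}, "resources": {}}


def choose_summary_strategy(initialize_params):
    """Pick a hypothetical strategy from the capabilities the client declared."""
    client_capabilities = initialize_params.get("capabilities", {})
    if "sampling" in client_capabilities:
        return "ask_client_to_sample"
    # Fallback: return the source text and let the model summarize it itself.
    return "return_source_text"
```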

If you plan to list the server in the directory, [Design tools that pass review](/docs/connectors/building/review-criteria#design-tools-that-pass-review) covers how to name, describe, and annotate tools.
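As a rough illustration of naming, describing, and annotating tools, this sketch defines one read-only tool and one destructive tool using the annotation fields from the MCP schema. Both tools, their parameters, and the `unannotated` check are hypothetical, and the review criteria page decides what a listing requires.

```python
# Hypothetical tool definitions, shaped like entries in a tools/list result
TOOLS = [
    {
        "name": "get_invoice",
        "description": "Return one invoice by ID, including its line items.",
        "inputSchema": {
            "type": "object",
            "properties": {"invoice_id": {"type": "string"}},
            "required": ["invoice_id"],
        },
        "annotations": {"title": "Get invoice", "readOnlyHint": True},
    },
    {
        "name": "delete_invoice",
        "description": "Permanently delete one draft invoice by ID.",
        "inputSchema": {
            "type": "object",
            "properties": {"invoice_id": {"type": "string"}},
            "required": ["invoice_id"],
        },
        "annotations": {
            "title": "Delete invoice",
            "readOnlyHint": False,
            "destructiveHint": True,
        },
    },
]


def unannotated(tools):
    """Return names of tools that set neither readOnlyHint nor destructiveHint."""
    hints = {"readOnlyHint", "destructiveHint"}
    return [tool["name"] for tool in tools if not hints & set(tool.get("annotations", {}))]
```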

### Design within the size and timeout limits

Keep tool results and tool call durations within these limits. They differ between the hosted surfaces and Claude Code.

| Limit | claude.ai and Desktop | Claude Code |
| - | - | - |
| Maximum tool result size | \~150,000 characters | 25,000 tokens, configurable with `MAX_MCP_OUTPUT_TOKENS` |
| Tool call timeout | 240 seconds per tool call | Configurable with `MCP_TOOL_TIMEOUT` |
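One way to stay inside both columns is to enforce tighter budgets on your side. This sketch uses roughly 2.5 characters per token, the ratio on the current tokenizer, which puts 25,000 tokens near 62,500 characters, and picks 50,000 characters and 200 seconds as safety margins. The 200-second margin and the function names are assumptions to tune against your own output.

```python
import asyncio

MAX_RESULT_CHARS = 50_000  # Margin under both size limits
TOOL_DEADLINE_SECONDS = 200  # Assumption: margin under the 240-second timeout
NOTICE = "\n[Truncated. Narrow the query to see more.]"


def fit_to_budget(text, limit=MAX_RESULT_CHARS):
    """Truncate text to limit characters; limit must exceed len(NOTICE)."""
    if len(text) <= limit:
        return text
    return text[: limit - len(NOTICE)] + NOTICE


async def run_tool(work, deadline=TOOL_DEADLINE_SECONDS):
    """Await a coroutine that returns text and wrap it as a tool result."""
    try:
        text = await asyncio.wait_for(work, timeout=deadline)
    except asyncio.TimeoutError:
        message = "The request took too long. Try a smaller range."
        return {"content": [{"type": "text", "text": message}], "isError": True}
    return {"content": [{"type": "text", "text": fit_to_budget(text)}], "isError": False}
```

Returning your own notice or error gives Claude something it can act on, such as retrying with a narrower query.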

If a tool starts a job that can outlast the timeout, such as a report export, see [MCP tasks for server authors](https://code.claude.com/docs/en/mcp#mcp-tasks-for-server-authors) for how to accept the job and report its result later. [MCP tasks in cloud sessions and claude.ai chats](https://code.claude.com/docs/en/mcp#mcp-tasks-in-the-cloud) lists where a connector call can become a task.
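The underlying idea is to accept the job quickly and hand back something to check later. This sketch shows that idea with a plain start-and-poll pair of tools, not the MCP tasks protocol itself. All names are hypothetical, and the in-memory store assumes a single server process.

```python
import uuid
from concurrent.futures import ThreadPoolExecutor

executor = ThreadPoolExecutor(max_workers=4)
jobs = {}  # Assumption: one process; use durable storage in production


def build_report(name):
    """Hypothetical stand-in for a slow export."""
    return f"report:{name}"


def start_export(name):
    """Hypothetical tool: queue the job and return its ID right away."""
    job_id = uuid.uuid4().hex
    jobs[job_id] = executor.submit(build_report, name)
    return {"job_id": job_id, "status": "running"}


def get_export_status(job_id):
    """Hypothetical tool: report progress without waiting for the job."""
    future = jobs.get(job_id)
    if future is None:
        return {"status": "unknown"}
    if not future.done():
        return {"status": "running"}
    if future.exception() is not None:
        return {"status": "failed"}
    return {"status": "done", "result": future.result()}
```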

Once your server advertises file transfers, also follow the [limits on file transfers](/docs/connectors/building/files#limits-on-file-transfers).

### Decide whether to support file uploads and downloads

File transfers let a tool receive a user's file from Claude or return a file to Claude, while the file's bytes travel outside the tool call and its result. To build them, see [Support file uploads and downloads](/docs/connectors/building/files).

### Decide whether to add interactive UI

An MCP App is interactive UI, such as a chart or map, that your MCP server renders inside a Claude conversation. It's optional, and you build it as part of the same server. [Get started with MCP Apps](/docs/connectors/building/mcp-apps/getting-started) shows an example and explains how to build your own.

## Test your server against Claude

You test against the real Claude client, not a staging environment. [Test your connector](/docs/connectors/building/testing) covers adding the server to Claude as a custom connector, validating auth flows with the MCP Inspector, tunneling a local server, and preparing a test account for Verified review. To connect and debug from the Claude Code command line, see the [Claude Code MCP quickstart](https://code.claude.com/docs/en/mcp-quickstart).
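Before you add the server to Claude, a quick smoke test can confirm that the endpoint answers at all. This sketch sends an `initialize` request over Streamable HTTP and accepts either a JSON or an event stream reply. It assumes the 2025-06-18 revision and an endpoint without authentication, and the client name and function names are hypothetical. It doesn't replace testing in Claude.

```python
import json
import urllib.request


def build_initialize_request(url):
    """Build the POST that opens an MCP connection."""
    message = {
        "jsonrpc": "2.0",
        "id": 1,
        "method": "initialize",
        "params": {
            "protocolVersion": "2025-06-18",  # Assumption: revision under test
            "capabilities": {},
            "clientInfo": {"name": "smoke-test", "version": "0.1.0"},  # Hypothetical
        },
    }
    headers = {
        "Content-Type": "application/json",
        # The client lists both types, and the server picks one.
        "Accept": "application/json, text/event-stream",
    }
    return urllib.request.Request(url, data=json.dumps(message).encode(), headers=headers)


def parse_reply(content_type, body, request_id=1):
    """Extract the JSON-RPC response from a JSON or event stream body."""
    if content_type.startswith("application/json"):
        return json.loads(body)
    # Events are separated by blank lines; their payload is in "data:" lines.
    for event in body.replace("\r\n", "\n").split("\n\n"):
        lines = [line[5:].lstrip(" ") for line in event.split("\n") if line.startswith("data:")]
        data = "\n".join(lines)
        if data:
            message = json.loads(data)
            if message.get("id") == request_id and "method" not in message:
                return message
    raise ValueError("no response found in the event stream")


def smoke_test(url):
    """Send initialize and return the serverInfo the server reports."""
    with urllib.request.urlopen(build_initialize_request(url), timeout=10) as response:
        reply = parse_reply(response.headers.get("Content-Type", ""), response.read().decode())
    return reply["result"]["serverInfo"]
```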

## Decide how people get your server

People add your server to Claude as a connector in one of these ways:

* **As a custom connector**: a user or an organization Owner adds it by entering its URL, with no review by Anthropic
* **From the directory**: you publish it in the directory after Anthropic approves it, so people find it in Claude. [Publish to the directory](/docs/directory/publish) covers who can submit and what review involves
* **Inside a plugin**: you bundle the server with the skills that teach Claude to use it, so people install both together. See [Plugin structure and testing](/docs/plugins/build)
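For the plugin route, the plugin's `.mcp.json` points at your hosted server. This sketch generates such a file, assuming the `mcpServers` layout with `type` and `url` fields that Claude Code uses for remote HTTP servers. The server name, URL, and function name are hypothetical, so check the layout against Plugin structure and testing.

```python
import json


def render_mcp_json(server_name, url):
    """Return .mcp.json text for one remote server."""
    # Assumption: this layout matches what the plugin loader expects.
    config = {"mcpServers": {server_name: {"type": "http", "url": url}}}
    return json.dumps(config, indent=2) + "\n"


# Hypothetical name and URL
print(render_mcp_json("example", "https://mcp.example.com/mcp"))
```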

Directory and custom connectors run on the same infrastructure. [Directory connectors vs custom connectors](/docs/connectors/building/directory-vs-custom) compares the two and explains when to offer both.

## Related resources

These resources cover the MCP protocol itself rather than Claude's client:

* **SDKs**: the [TypeScript](https://github.com/modelcontextprotocol/typescript-sdk) and [Python](https://github.com/modelcontextprotocol/python-sdk) SDKs contain server implementation examples
* **Protocol specification**: [modelcontextprotocol.io](https://modelcontextprotocol.io)
* **Authorization specification**: read the [authorization spec](https://modelcontextprotocol.io/specification/latest/basic/authorization), especially the third-party service flows
* **MCP Inspector**: validate auth flows outside Claude with the [inspector](https://modelcontextprotocol.io/docs/tools/inspector)

## Next steps

* [Authentication for connectors](/docs/connectors/building/authentication): pick an authentication type and meet Claude's OAuth requirements
* [Test your connector](/docs/connectors/building/testing): add your server as a custom connector and debug connection failures
* [Plugin structure and testing](/docs/plugins/build): bundle your connector with skills so people install both together
* [Publish to the directory](/docs/directory/publish): submit your connector for review so people find it in claude.ai on the web, the desktop and mobile apps, and Cowork. Anyone on a paid Claude plan can submit; on Team and Enterprise plans, an Owner submits