# Lazy authentication for MCP servers
Source: https://claude.com/docs/connectors/building/lazy-authentication

Let users call public tools immediately and defer OAuth until a protected tool is actually invoked.

A connector that uses OAuth sign-in normally asks each person to sign in as soon as they add it. With lazy authentication, sometimes called mixed auth, your MCP server lets Claude connect, list tools, and call the tools that don't need the person's account right away, and asks for sign-in only when Claude calls a tool that does. A product catalog can be browsed anonymously, for example, while an order history can't.

When Claude reaches a protected tool, it shows the sign-in prompt inline in the conversation, and after the person signs in it retries the same tool call. The challenge your server sends to trigger that prompt follows the [MCP authorization specification](https://modelcontextprotocol.io/specification/latest/basic/authorization).

This page is for developers whose MCP server has some tools that work without the user's identity. It walks through excerpts from an example Express server, a single `src/index.ts` file built on `@modelcontextprotocol/sdk` over Streamable HTTP, to show what your own server needs at each step. For the OAuth requirements every server must meet regardless of when it asks for sign-in, see [Authentication for connectors](/docs/connectors/building/authentication).

## See what the user experiences

A user of a lazy-auth connector goes through these steps:

1. They add your connector and start using it. Claude calls your public tools with no sign-in prompt.
2. They ask for something that needs their account. Claude calls the protected tool, your server refuses it, and an inline **Connect** card appears in the conversation.
3. They click **Connect** and sign in to your service in a popup.
4. Claude retries the same tool call automatically with the new token, and the turn continues with no context lost.

> [!NOTE]
>
> If the user's organization has [Enterprise Managed Auth](/docs/connectors/building/enterprise-managed-auth) configured for your connector, the same refusal triggers a silent token exchange instead of the **Connect** card. Claude retries the tool call automatically and the user sees no prompt.

## Build lazy authentication on your server

Your MCP server and your authorization server each have a part in making lazy authentication work.

### Decide which tools need the user's account

Split your tools into the ones anyone can call and the ones that act on the signed-in user's data. Claude can call the first group before sign-in, so keep it to tools that are safe without an identity, such as browsing a public catalog.

In the example server, `list_products` is public and `get_my_orders` is protected. The protected names go in a `PROTECTED_TOOLS` set that the [HTTP handler's gate](#answer-a-protected-call-with-401-before-the-mcp-sdk-runs) checks. List your own protected tools there.
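
The gate treats any tool missing from `PROTECTED_TOOLS` as public, so a forgotten entry exposes a tool. One way to guard against that is a minimal sketch like this, which derives the set from a table and fails at startup if a tool is unclassified. `TOOL_ACCESS` and `assertAllToolsClassified` are hypothetical names, not part of the example server or the SDK:

```ts
type ToolAccess = "public" | "protected";

// Hypothetical table: each tool states whether it needs the user's account.
const TOOL_ACCESS: Record<string, ToolAccess> = {
  list_products: "public",
  get_my_orders: "protected",
};

// Derive the set the gate checks instead of maintaining it by hand.
const PROTECTED_TOOLS = new Set(
  Object.entries(TOOL_ACCESS)
    .filter(([, access]) => access === "protected")
    .map(([name]) => name),
);

// Hypothetical startup check: pass the names of every tool you register.
function assertAllToolsClassified(registered: string[]): void {
  const known = Object.keys(TOOL_ACCESS);
  const missing = registered.filter((name) => !known.includes(name));
  if (missing.length > 0) {
    throw new Error(`Unclassified tools: ${missing.join(", ")}`);
  }
}
```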

### Answer a protected call with 401 before the MCP SDK runs

Claude starts sign-in only when the HTTP request itself fails with `401 Unauthorized` and a [`WWW-Authenticate`](https://datatracker.ietf.org/doc/html/rfc6750#section-3) header. A tool handler can't produce that response: once the MCP SDK is running a tool, whatever the handler returns is wrapped in a `200`. The check has to run in your HTTP handler, on the parsed JSON-RPC body, before the request reaches the SDK.

On your server, when a request is a `tools/call` for a protected tool and carries no valid bearer token:

* Respond with HTTP status `401`
* Set a `WWW-Authenticate: Bearer` header whose `resource_metadata` parameter points at your [protected resource metadata](#serve-the-discovery-documents) document
* Optionally add a `scope` parameter naming the minimum scopes your protected tools need
* Return from the handler before calling the MCP SDK, and keep the check before `transport.handleRequest` even if your server uses stateful Streamable HTTP sessions

The response Claude expects looks like this:

```http theme={null}
HTTP/1.1 401 Unauthorized
WWW-Authenticate: Bearer error="invalid_token", error_description="Authentication required for this tool", resource_metadata="https://example.com/.well-known/oauth-protected-resource/mcp", scope="orders:read"

{"error":"invalid_token","error_description":"Authentication required for this tool"}
```

The `401` status and the `WWW-Authenticate` header carry the signal, and the body is advisory. The `scope` parameter tells Claude which scopes to request during authorization. If you omit it, Claude requests every scope your protected resource metadata advertises in `scopes_supported`, plus `offline_access` if your authorization server metadata lists it, which can produce an over-broad consent prompt.
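
To preview what a consent prompt will ask for, you can model that rule in a few lines. This is a sketch of the behavior described above, not Claude's own code. `initialScopes` and its field names are hypothetical:

```ts
// Hypothetical input shape for this sketch.
interface ScopeSources {
  challengeScope?: string; // the scope parameter on your 401, if any
  resourceScopes: string[]; // scopes_supported in protected resource metadata
  authServerScopes: string[]; // scopes_supported in authorization server metadata
}

function initialScopes(sources: ScopeSources): string[] {
  // A scope parameter names the scopes to request.
  // Without one, every advertised scope is requested.
  const scopes = new Set(
    sources.challengeScope
      ? sources.challengeScope.split(" ").filter(Boolean)
      : sources.resourceScopes
  );
  if (sources.authServerScopes.includes("offline_access")) {
    scopes.add("offline_access");
  }
  return Array.from(scopes);
}
```

With `scope="orders:read"` on the `401`, the model returns `orders:read`, plus `offline_access` if your authorization server metadata lists it. Without it, the list grows with every scope you advertise.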

In the example server's `POST /mcp` handler, three pieces do the work: the `PROTECTED_TOOLS` set, the `WWW_AUTHENTICATE` header value with its `resource_metadata` URL, and the gate that sends the `401` and returns before the SDK transport is created. Those lines are highlighted:

```ts src/index.ts {1,22-26,39-47} theme={null}
const PROTECTED_TOOLS = new Set(["get_my_orders"]); // tools that need the user's account

function callsProtectedTool(body: unknown): boolean {
  const messages = Array.isArray(body) ? body : [body];
  for (const msg of messages) {
    if (
      msg &&
      typeof msg === "object" &&
      (msg as { method?: unknown }).method === "tools/call"
    ) {
      const name = (msg as { params?: { name?: unknown } }).params?.name;
      if (typeof name === "string" && PROTECTED_TOOLS.has(name)) {
        return true;
      }
    }
  }
  return false;
}

// Claude starts sign-in only on HTTP 401 with this header.
// resource_metadata is where Claude looks up your authorization server.
const WWW_AUTHENTICATE =
  `Bearer error="invalid_token", ` +
  `error_description="Authentication required for this tool", ` +
  `resource_metadata="${BASE_URL}/.well-known/oauth-protected-resource/mcp", ` +
  `scope="orders:read"`;

async function handleMcpPost(req: Request, res: Response): Promise<void> {
  // The gate reads req.body, so mount express.json() on /mcp before this handler.
  // Refuse a request that it didn't parse.
  if (req.body === undefined) {
    res.sendStatus(415);
    return;
  }
  const token = extractBearer(req);
  const authed = await isTokenValid(token);

  // The gate. initialize, tools/list, and public tool calls fall through.
  if (!authed && callsProtectedTool(req.body)) {
    res
      .status(401)
      .set("WWW-Authenticate", WWW_AUTHENTICATE)
      .json({
        error: "invalid_token",
        error_description: "Authentication required for this tool",
      });
    return; // Return here, before the SDK, or the refusal turns into a 200 tool result.
  }

  const transport = new StreamableHTTPServerTransport({
    sessionIdGenerator: undefined,
    enableJsonResponse: true,
  });
  const mcp = buildMcpServer(authed ? "demo-user" : null);
  await mcp.connect(transport);
  await transport.handleRequest(req, res, req.body);
}

app.post("/mcp", (req, res) => {
  handleMcpPost(req, res).catch((err) => {
    console.error("mcp request error", err);
    if (!res.headersSent) {
      res.status(500).json({
        jsonrpc: "2.0",
        error: { code: -32603, message: "Internal error" },
        id: null,
      });
    }
  });
});
```

`initialize`, `tools/list`, and calls to `list_products` never trigger the gate's `401`, so the public tools are fully usable before sign-in. When the user already has a valid token, every request carries it, whether the tool is public or protected, and the gate lets the request through.
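
The excerpt doesn't show `extractBearer()`. A minimal sketch of one, assuming it returns `null` when no usable token is present, follows the `Authorization: Bearer` syntax in RFC 6750 section 2.1. The `HasAuthHeader` type is a hypothetical stand-in for the part of an Express request it reads:

```ts
// Hypothetical stand-in for the part of an Express request this function reads.
interface HasAuthHeader {
  headers: { authorization?: string };
}

// "Bearer", one or more spaces, then a b64token. The scheme is case-insensitive.
const BEARER_PATTERN = /^Bearer +([A-Za-z0-9\-._~+/]+=*)$/i;

// Assumption: null means "no token", which isTokenValid() then treats as invalid.
function extractBearer(req: HasAuthHeader): string | null {
  const match = BEARER_PATTERN.exec(req.headers.authorization ?? "");
  return match ? match[1] : null;
}
```

Returning `null` instead of throwing keeps a missing or malformed header on the anonymous path, where public tools still work and protected tools get the `401`.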

The example server's `isTokenValid()` is a stub. In your server, replace it with real verification in one of two ways:

* Validate the JWT yourself: verify its signature, then check that `iss` matches your authorization server, that `aud` equals the `resource` value you advertise in your protected resource metadata, and that `exp` hasn't passed
* Use [RFC 7662](https://datatracker.ietf.org/doc/html/rfc7662) token introspection against your identity provider

Refuse a token that was issued for another service, and return `false` rather than throwing for every token that fails the check. If `isTokenValid()` throws an error, the example answers `500`, even for public tools. Because Claude starts sign-in only on a `401`, the user never sees the prompt.
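
A minimal sketch of the JWT option, using only `node:crypto`, shows the order of the checks and the return-`false` behavior. It assumes your issuer signs with RS256 and that you already hold its public key. `isJwtValid` and `JwtExpectations` are hypothetical names:

```ts
import * as crypto from "node:crypto";

// Hypothetical configuration for this sketch.
interface JwtExpectations {
  publicKey: crypto.KeyObject; // assumption: the issuer's RSA public key
  issuer: string; // your authorization server
  resource: string; // the resource value in your protected resource metadata
}

function isJwtValid(
  token: string | null,
  expected: JwtExpectations,
  nowSeconds: number = Date.now() / 1000,
): boolean {
  try {
    const parts = (token ?? "").split(".");
    if (parts.length !== 3) return false;
    const [header, payload, signature] = parts;
    const decode = (part: string) =>
      JSON.parse(Buffer.from(part, "base64url").toString("utf8"));

    // Pin the algorithm (assumption: RS256) so the token can't choose its own.
    if (decode(header).alg !== "RS256") return false;

    // Verify the signature before trusting any claim.
    const signed = crypto.verify(
      "sha256",
      Buffer.from(`${header}.${payload}`),
      expected.publicKey,
      Buffer.from(signature, "base64url"),
    );
    if (!signed) return false;

    const claims = decode(payload);
    // A JWT's aud can be a single string or an array of strings.
    const audiences = Array.isArray(claims.aud) ? claims.aud : [claims.aud];
    return (
      claims.iss === expected.issuer &&
      audiences.includes(expected.resource) &&
      typeof claims.exp === "number" &&
      claims.exp > nowSeconds
    );
  } catch {
    // Malformed input counts as an invalid token, so the gate answers 401, not 500.
    return false;
  }
}
```

The sketch leaves out key rotation, clock skew, and the `nbf` claim. In production, a maintained JWT library is usually the better choice.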

#### Don't wrap the refusal in a 200 tool error

A successful HTTP response that wraps a tool error doesn't start sign-in. This is the shape to avoid:

```http theme={null}
HTTP/1.1 200 OK

{"jsonrpc":"2.0","result":{"isError":true,"content":[{"type":"text","text":"Please sign in"}]},"id":1}
```

> [!WARNING]
>
> A `200` with `isError: true` is an application-level tool failure. Claude passes the error text to the model as the tool result and moves on without an auth prompt. Only a transport-level `401` causes Claude to pause the call, run the OAuth flow, and retry. A `403` triggers re-authentication only when accompanied by `WWW-Authenticate: Bearer error="insufficient_scope"` for [scope step-up](#ask-for-more-scope-with-403), and any other `403` is surfaced as a terminal error. If users see "please sign in" text in the chat instead of a **Connect** button, the server is returning a `200` tool error instead of a `401`.
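
These rules can be condensed into a small function for your own tests. It's a sketch of the documented behavior, not Claude's implementation, and `expectedOutcome` and the outcome labels are hypothetical:

```ts
// Hypothetical labels for how a response is handled.
type Outcome = "sign-in" | "step-up" | "terminal-error" | "tool-result" | "other";

function expectedOutcome(status: number, wwwAuthenticate: string | null): Outcome {
  const challenge = wwwAuthenticate ?? "";

  // Sign-in needs both the 401 status and the header.
  if (status === 401 && challenge !== "") return "sign-in";

  // A 403 re-authenticates only with the insufficient_scope challenge.
  if (status === 403) {
    return /^Bearer\b.*\berror="insufficient_scope"/i.test(challenge)
      ? "step-up"
      : "terminal-error";
  }

  // A 200 reaches the model as a tool result, even when isError is true.
  if (status === 200) return "tool-result";

  return "other"; // not covered by the rules on this page
}
```

The response body never appears as an input, because only the status and header decide whether a prompt appears.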

### Serve the discovery documents

After the `401`, Claude needs to find out where to send the user to sign in, and nothing about your server is hard-coded in Claude. It fetches the `resource_metadata` URL from your `WWW-Authenticate` header, which serves your protected resource metadata: a small [RFC 9728](https://datatracker.ietf.org/doc/html/rfc9728) JSON document that names your MCP endpoint as the `resource` and lists the authorization server that issues tokens for it. Claude then fetches that authorization server's [RFC 8414](https://datatracker.ietf.org/doc/html/rfc8414) metadata to find its `/authorize` and `/token` endpoints.

On your server:

* Serve the protected resource metadata at `/.well-known/oauth-protected-resource/<your-mcp-path>`, the path-suffixed form clients try first when your MCP URL has a path such as `/mcp`, and at `/.well-known/oauth-protected-resource`
* Set `resource` to your MCP endpoint URL and `authorization_servers` to your real issuer
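
The path-suffixed form puts the well-known segment between the host and the MCP path. A minimal sketch that derives both locations, assuming the MCP URL has no query string, with `metadataUrls` as a hypothetical helper name:

```ts
// Hypothetical helper. Assumption: mcpUrl has no query string.
function metadataUrls(mcpUrl: string): string[] {
  const { origin, pathname } = new URL(mcpUrl);
  const root = `${origin}/.well-known/oauth-protected-resource`;
  // With no path there is only the root form. Otherwise the suffixed form comes first.
  return pathname === "/" ? [root] : [`${root}${pathname}`, root];
}
```

For `https://example.com/mcp`, the first entry is `https://example.com/.well-known/oauth-protected-resource/mcp`, the same URL the `401` example sends as `resource_metadata`.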

In the example server, one function builds the protected resource metadata document and two routes serve it. The `resource` and `authorization_servers` fields and the path-suffixed route are highlighted:

```ts src/index.ts {3-4,15} theme={null}
function protectedResourceMetadata() {
  return {
    resource: `${BASE_URL}/mcp`, // must match the MCP URL the user adds in Claude
    authorization_servers: [BASE_URL], // your issuer; the example is its own
    bearer_methods_supported: ["header"],
  };
}

app.get("/.well-known/oauth-protected-resource", (_req, res) => {
  res.json(protectedResourceMetadata());
});

// Path-suffixed variant per RFC 9728 section 3.1. Clients try this first
// when the resource URL has a path component (/mcp).
app.get("/.well-known/oauth-protected-resource/mcp", (_req, res) => {
  res.json(protectedResourceMetadata());
});
```

The example server acts as its own authorization server with stub `/authorize` and `/token` handlers. When you point `authorization_servers` at your real issuer, delete those stubs.

### Identify Claude with a client ID metadata document

Before your authorization server shows a consent screen, it has to know which app is asking. The example identifies Claude with a Client ID Metadata Document (CIMD), defined in [draft-ietf-oauth-client-id-metadata-document](https://datatracker.ietf.org/doc/draft-ietf-oauth-client-id-metadata-document/).

With CIMD, Claude's `client_id` is an HTTPS URL, and your authorization server fetches it during `/authorize` to read Claude's registration details. That means you don't register Claude ahead of time, keep a client database, or run a Dynamic Client Registration (DCR) endpoint.

Your `/authorize` endpoint should:

* Fetch the `client_id` URL and check that the document's own `client_id` field equals that URL
* Check the requested `redirect_uri` exactly against the document's `redirect_uris`, matching loopback URIs as [Match loopback redirect URIs without the port](#match-loopback-redirect-uris-without-the-port) describes. You can additionally require non-loopback `redirect_uris` to share the `client_id` URL's origin
* On the consent screen, name the host of the `client_id` URL as the app asking for access, not the document's `client_name`, because the document is self-asserted
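
These checks can be sketched as follows, assuming Node 18 or later for the global `fetch`. `checkClientDocument`, `resolveClient`, and the five-second timeout are hypothetical choices. The default matcher is an exact comparison, so pass your own to allow loopback ports:

```ts
// Only the fields this sketch reads. Both are untrusted input.
interface ClientDocument {
  client_id?: unknown;
  redirect_uris?: unknown;
}

type RedirectMatcher = (requested: string, registered: string) => boolean;

// Hypothetical helper. Returns the name to show on the consent screen, or throws.
function checkClientDocument(
  clientId: string,
  redirectUri: string,
  doc: ClientDocument,
  matches: RedirectMatcher = (a, b) => a === b,
): string {
  if (doc.client_id !== clientId) {
    throw new Error("The document's client_id doesn't equal its URL");
  }
  const registered: unknown[] = Array.isArray(doc.redirect_uris) ? doc.redirect_uris : [];
  if (!registered.some((uri) => typeof uri === "string" && matches(redirectUri, uri))) {
    throw new Error("redirect_uri isn't listed in the document");
  }
  // Show the URL's host, not the self-asserted client_name.
  return new URL(clientId).host;
}

// Hypothetical helper that fetches the document, then runs the checks.
async function resolveClient(
  clientId: string,
  redirectUri: string,
  matches?: RedirectMatcher,
): Promise<string> {
  if (new URL(clientId).protocol !== "https:") {
    throw new Error("client_id must be an HTTPS URL");
  }
  const res = await fetch(clientId, {
    redirect: "error", // assumption: don't follow redirects
    signal: AbortSignal.timeout(5000), // assumption: five seconds is enough
  });
  if (!res.ok) throw new Error(`Fetching client_id failed with ${res.status}`);
  const doc = (await res.json()) as ClientDocument;
  return checkClientDocument(clientId, redirectUri, doc, matches);
}
```

Because the caller chooses the URL your server fetches, a production version should also refuse private network addresses and cap the response size.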

Your authorization server advertises CIMD support in its own metadata, the [RFC 8414](https://datatracker.ietf.org/doc/html/rfc8414) document Claude fetches after reading `authorization_servers`. Serve it at the RFC 8414 well-known path, which for the example's issuer is `/.well-known/oauth-authorization-server`. In the example, the two values Claude checks before it uses CIMD are highlighted:

```ts src/index.ts {9,11} theme={null}
function authorizationServerMetadata() {
  return {
    issuer: BASE_URL,
    authorization_endpoint: `${BASE_URL}/authorize`,
    token_endpoint: `${BASE_URL}/token`,
    scopes_supported: ["profile", "orders:read"],
    response_types_supported: ["code"],
    grant_types_supported: ["authorization_code", "refresh_token"],
    token_endpoint_auth_methods_supported: ["none"], // Claude's CIMD client is a public client
    code_challenge_methods_supported: ["S256"],
    client_id_metadata_document_supported: true, // tells Claude it can send its client_id URL
  };
}
```

> [!NOTE]
>
> Claude normally selects CIMD only when the authorization-server metadata advertises both `client_id_metadata_document_supported: true` and `"none"` in `token_endpoint_auth_methods_supported`. Otherwise it looks for a `registration_endpoint`. The `"none"` value is required because Claude's CIMD client then authenticates as a public client with `token_endpoint_auth_method: "none"`, so the token endpoint must accept [PKCE](https://datatracker.ietf.org/doc/html/rfc7636)-only requests without a client secret. If the metadata lists `private_key_jwt`, Claude can present a second, confidential metadata document instead, as [DCR and CIMD details](/docs/connectors/building/authentication#dcr-and-cimd-details) describes.
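
With no client secret, the PKCE check is what ties a `/token` request to the `/authorize` request that started it. A minimal sketch of the `S256` comparison from RFC 7636, assuming you stored `code_challenge` with the authorization code, with `pkceMatches` as a hypothetical name:

```ts
import { createHash } from "node:crypto";

// RFC 7636 section 4.1: 43 to 128 unreserved characters.
const VERIFIER_PATTERN = /^[A-Za-z0-9\-._~]{43,128}$/;

// Hypothetical helper. Assumption: storedChallenge was saved during /authorize.
function pkceMatches(codeVerifier: string, storedChallenge: string): boolean {
  if (!VERIFIER_PATTERN.test(codeVerifier)) return false;
  // S256: BASE64URL(SHA256(ASCII(code_verifier))), without padding.
  const computed = createHash("sha256").update(codeVerifier, "ascii").digest("base64url");
  return computed === storedChallenge;
}
```

When the values don't match, RFC 7636 section 4.6 has the token endpoint answer with an `invalid_grant` error.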

When you move to a real issuer, keep `client_id_metadata_document_supported: true` in its metadata to preserve registration-free onboarding for Claude clients.
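
Before switching, you can check the new issuer's metadata for the two values Claude looks for. A minimal sketch, assuming you've already fetched and parsed the document, with `cimdGaps` as a hypothetical name. It covers only the public-client case, not `private_key_jwt`:

```ts
// Only the metadata fields this sketch reads.
interface IssuerMetadata {
  client_id_metadata_document_supported?: boolean;
  token_endpoint_auth_methods_supported?: string[];
}

// Hypothetical helper. An empty array means both values are present.
function cimdGaps(metadata: IssuerMetadata): string[] {
  const gaps: string[] = [];
  if (metadata.client_id_metadata_document_supported !== true) {
    gaps.push("client_id_metadata_document_supported must be true");
  }
  if (!(metadata.token_endpoint_auth_methods_supported ?? []).includes("none")) {
    gaps.push('token_endpoint_auth_methods_supported must include "none"');
  }
  return gaps;
}
```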

#### Match loopback redirect URIs without the port

Claude Code is a native client, and native apps bind an ephemeral port at runtime, so the `redirect_uri` Claude Code sends carries a port your `redirect_uris` check can't know in advance. When you compare a requested `redirect_uri` against the document:

* Compare loopback IP values such as `http://127.0.0.1/…` and `http://[::1]/…` with the port ignored, per [RFC 8252 section 7.3](https://datatracker.ietf.org/doc/html/rfc8252#section-7.3)
* Apply the same port-agnostic match to `http://localhost/…`. RFC 8252 section 8.3 discourages `localhost`, but Claude Code declares it in its CIMD, so accept it for compatibility
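
Both rules fit in one comparison function. A minimal sketch using the standard `URL` class, with `redirectUriMatches` as a hypothetical name:

```ts
// URL.hostname keeps the brackets on IPv6 addresses.
const LOOPBACK_HOSTS = new Set(["127.0.0.1", "[::1]", "localhost"]);

// Hypothetical helper: exact match, except that loopback ports are ignored.
function redirectUriMatches(requested: string, registered: string): boolean {
  if (requested === registered) return true;
  try {
    const req = new URL(requested);
    const reg = new URL(registered);
    // Only http loopback registrations get the relaxed comparison.
    if (reg.protocol !== "http:" || !LOOPBACK_HOSTS.has(reg.hostname)) return false;
    // Clear both ports. Scheme, host, path, and query must still be equal.
    req.port = "";
    reg.port = "";
    return req.href === reg.href;
  } catch {
    return false; // either value wasn't a valid URL
  }
}
```

With a hypothetical `/callback` path, `http://127.0.0.1:53124/callback` matches a registered `http://127.0.0.1/callback`. It doesn't match `http://localhost/callback`, because only the port is relaxed, not the host.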

### Ask for more scope with 403

When a signed-in user calls a tool that needs a scope their token lacks, your server can ask Claude to re-authorize them instead of failing the call. This is the MCP specification's [Step-Up Authorization Flow](https://modelcontextprotocol.io/specification/2025-11-25/basic/authorization#step-up-authorization-flow). From the same gate in your HTTP handler, return `403 Forbidden` with a [`WWW-Authenticate`](https://datatracker.ietf.org/doc/html/rfc6750#section-3.1) challenge that names the scopes:

```http theme={null}
HTTP/1.1 403 Forbidden
WWW-Authenticate: Bearer error="insufficient_scope", scope="orders:write"
```

Claude prompts the user to re-authorize and, on consent, retries the same tool call with the new token. The scopes Claude requests on that re-authorization are the union of two sources:

* **Your `403` challenge**: the scopes named in its `scope` parameter. List every scope the user still needs alongside the newly required ones, not only the one that's missing, because scopes the user picked up in an earlier step-up aren't reliably carried forward into the next one. This is the [MCP spec's recommended approach](https://modelcontextprotocol.io/specification/2025-11-25/basic/authorization#runtime-insufficient-scope-errors), and it avoids depending on the client to remember the rest
* **Your discovery scope**: the `scope` parameter on your initial `401` `WWW-Authenticate` response, or your protected resource metadata's `scopes_supported` if you don't send one
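
One simple way to build that challenge is to repeat every scope the token already has and add the tool's requirements. This is a minimal sketch that assumes the user still needs all of their current scopes. `TOOL_SCOPES`, `cancel_order`, and `stepUpChallenge` are hypothetical names:

```ts
// Hypothetical mapping. cancel_order isn't in the example server.
const TOOL_SCOPES = new Map<string, string[]>([
  ["get_my_orders", ["orders:read"]],
  ["cancel_order", ["orders:write"]],
]);

// Returns the WWW-Authenticate value for a 403, or null if the token suffices.
function stepUpChallenge(tool: string, granted: string[]): string | null {
  const required = TOOL_SCOPES.get(tool) ?? [];
  if (required.every((scope) => granted.includes(scope))) return null;

  // Assumption: every granted scope is still needed, so list it again.
  const scopes = Array.from(new Set(granted.concat(required)));
  return `Bearer error="insufficient_scope", scope="${scopes.join(" ")}"`;
}
```

For a token with `orders:read` calling `cancel_order`, the challenge names `orders:read orders:write`, so the new token doesn't lose read access.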

If your `403` carries `error="insufficient_scope"` but omits the `scope` parameter, Claude still recognizes step-up and runs its normal scope selection: the discovery-time `WWW-Authenticate` scope first, then your protected resource metadata's `scopes_supported`, then the authorization server metadata's `scopes_supported`.
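
The union rule and the fallback order can be modeled together to predict what a re-authorization asks for. This is a sketch of the documented behavior, not Claude's code. `stepUpScopes` and its field names are hypothetical:

```ts
// Hypothetical input shape for this sketch.
interface StepUpSources {
  challengeScope?: string; // scope on your 403, if any
  discoveryScope?: string; // scope on your initial 401, if any
  resourceScopes?: string[]; // protected resource metadata scopes_supported, if any
  authServerScopes: string[]; // authorization server metadata scopes_supported
}

function stepUpScopes(sources: StepUpSources): string[] {
  const split = (value: string) => value.split(" ").filter(Boolean);

  // The discovery scope is the 401's scope, else the resource's scopes_supported.
  const discovery = sources.discoveryScope
    ? split(sources.discoveryScope)
    : sources.resourceScopes;

  // With a scope on the 403, request the union of both sources.
  if (sources.challengeScope) {
    return Array.from(new Set(split(sources.challengeScope).concat(discovery ?? [])));
  }

  // Without one, fall back. The authorization server's scopes_supported comes last.
  return discovery ?? sources.authServerScopes;
}
```

The last branch shows the risk of omitting `scope`: if your `401` named only `orders:read`, the re-authorization asks for `orders:read` again rather than the missing scope.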

### Allow for discovery caching

After you change `scopes_supported` or any other discovery field, allow about five minutes before Claude uses the new values. Claude keeps a global cache, keyed by URL, of your protected resource metadata and the authorization-server metadata it points to, with a staleness window of about five minutes by default.

How the cache is keyed and refreshed determines when a change reaches your users:

* **One cache entry per server URL**: all Claude users connecting to the same server URL share a single entry, and distinct URLs, such as staging versus production, cache independently. There is no per-user expiry to wait for
* **Lazy refresh**: the first authorization that successfully re-runs discovery after the window has elapsed picks up the new value, and it then propagates to everyone
* **Stale on failure**: if a refresh fails, Claude serves the stale entry and tries again on a later request, so an unreachable discovery endpoint doesn't immediately break existing connections. It only delays the change
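
The three properties can be sketched as a small model, which may help when you reason about a rollout. It illustrates the behavior described above and isn't Claude's cache. `createCacheModel` is a hypothetical name, and the loader is synchronous only to keep the sketch short:

```ts
// Hypothetical model. load stands in for running discovery and may throw.
function createCacheModel<T>(load: (url: string) => T, windowMs: number = 5 * 60 * 1000) {
  // One entry per URL, shared by every caller.
  const entries = new Map<string, { value: T; fetchedAt: number }>();

  return function lookup(url: string, nowMs: number): T {
    const entry = entries.get(url);
    if (entry && nowMs - entry.fetchedAt < windowMs) return entry.value;

    // Lazy refresh: only a lookup after the window triggers a reload.
    try {
      const value = load(url);
      entries.set(url, { value, fetchedAt: nowMs });
      return value;
    } catch (err) {
      // Stale on failure: fetchedAt is unchanged, so the next lookup tries again.
      if (entry) return entry.value;
      throw err;
    }
  };
}
```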

## Test the lazy-auth path

You can confirm the public and protected paths with `curl` and Claude Code against your own server before connecting it to Claude as a custom connector, then check the sign-in prompt in a conversation. The commands below use `http://localhost:3000/mcp` as the server URL and the example's tool names; substitute your own.

**1. Call a public tool without a token**

In a terminal, send a `tools/call` for a public tool with no `Authorization` header. The `-i` flag prints the status line and headers:

```bash theme={null}
curl -si http://localhost:3000/mcp \
  -H 'Content-Type: application/json' \
  -H 'Accept: application/json, text/event-stream' \
  -d '{"jsonrpc":"2.0","id":1,"method":"tools/call","params":{"name":"list_products","arguments":{}}}'
```

The server answers `200 OK` with the JSON-RPC tool result and no `WWW-Authenticate` header.

**2. Call a protected tool without a token**

Send the same request for a protected tool:

```bash theme={null}
curl -si http://localhost:3000/mcp \
  -H 'Content-Type: application/json' \
  -H 'Accept: application/json, text/event-stream' \
  -d '{"jsonrpc":"2.0","id":2,"method":"tools/call","params":{"name":"get_my_orders","arguments":{}}}'
```

The server answers `401 Unauthorized` with a `WWW-Authenticate` header carrying `resource_metadata`. If you see `200` with `isError: true` instead, your server is returning a tool error rather than failing the HTTP request.
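
To repeat these two checks in an automated test, you can send the same requests from code. A minimal sketch, assuming Node 18 or later for the global `fetch` and tools that accept empty arguments, with `checkLazyAuth` and `FetchLike` as hypothetical names:

```ts
// Hypothetical type covering the parts of fetch this sketch uses.
type FetchLike = (
  url: string,
  init: { method: string; headers: Record<string, string>; body: string },
) => Promise<{ status: number; headers: { get(name: string): string | null } }>;

// Hypothetical helper. Returns a list of problems, empty when both paths behave.
async function checkLazyAuth(
  mcpUrl: string,
  publicTool: string,
  protectedTool: string,
  send: FetchLike = fetch,
): Promise<string[]> {
  // Same request as the curl commands: no Authorization header.
  const call = (id: number, name: string) =>
    send(mcpUrl, {
      method: "POST",
      headers: {
        "Content-Type": "application/json",
        Accept: "application/json, text/event-stream",
      },
      body: JSON.stringify({
        jsonrpc: "2.0",
        id,
        method: "tools/call",
        params: { name, arguments: {} }, // assumption: no arguments required
      }),
    });

  const problems: string[] = [];
  const open = await call(1, publicTool);
  if (open.status !== 200) problems.push(`${publicTool}: expected 200, got ${open.status}`);

  const gated = await call(2, protectedTool);
  if (gated.status !== 401) problems.push(`${protectedTool}: expected 401, got ${gated.status}`);
  if (!(gated.headers.get("WWW-Authenticate") ?? "").includes("resource_metadata=")) {
    problems.push(`${protectedTool}: WWW-Authenticate lacks resource_metadata`);
  }
  return problems;
}
```

Against the example, call `checkLazyAuth("http://localhost:3000/mcp", "list_products", "get_my_orders")` and expect an empty array.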

**3. Check both paths from Claude Code**

If you have [Claude Code](https://code.claude.com/docs/en/setup) installed and you're signed in, you can see how a Claude client treats each path before you set up a tunnel, because Claude Code connects to a `localhost` server directly. In your terminal, from your server's project folder, add the server:

```bash theme={null}
claude mcp add --transport http authtest http://localhost:3000/mcp
```

Then check the connection:

```bash theme={null}
claude mcp list
```

The list shows `authtest: http://localhost:3000/mcp (HTTP) - ✔ Connected` with no sign-in, because connecting and listing tools never trigger the gate's `401`. Next, have Claude call the public tool with [`claude -p`](https://code.claude.com/docs/en/headless), which sends one prompt and prints the answer:

```bash theme={null}
claude -p "List the products from the authtest server." --allowedTools mcp__authtest__list_products
```

Claude reports the products and no sign-in prompt appears. Run the same command asking for your orders with `--allowedTools mcp__authtest__get_my_orders`. The tool result Claude receives is `MCP server "authtest" needs you to sign in again (run /mcp to re-authenticate)` rather than order data.

To sign in from Claude Code, run `/mcp` in an interactive session as [Authenticate with remote MCP servers](https://code.claude.com/docs/en/mcp#authenticate-with-remote-mcp-servers) describes. When you're done testing, run `claude mcp remove authtest`.

**4. Add the server to Claude as a custom connector**

Claude reaches custom connectors from Anthropic's infrastructure, so `localhost` isn't reachable directly. To add a local server:

1. Expose the server over a public HTTPS tunnel, such as `cloudflared tunnel --url http://localhost:3000` or `ngrok http 3000`. Keep the tunnel up only while you test, because it exposes your local server publicly and the example's `/authorize`, `/token`, and `isTokenValid()` are stubs that treat anyone as signed in.
2. In Claude, go to the [Connectors directory](https://claude.ai/customize/connectors) and select **Add**, then **Add custom connector**.
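3. Enter the tunnel's `/mcp` URL. It must match the `resource` value in your protected resource metadata, so make sure the example's `BASE_URL` is the tunnel's address.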

See [Test a local server](/docs/connectors/building/testing#test-a-local-server) for details. If your app comes from the SDK's `createMcpExpressApp()`, that section also shows the `allowedHosts` option you need before requests through the tunnel succeed.

**5. Try both paths in a conversation**

1. Ask Claude to list products. No sign-in prompt appears.
2. Ask for your orders. The inline **Connect** card appears, and after you authenticate the same call completes.

## Next steps

* [Authentication for connectors](/docs/connectors/building/authentication): check the OAuth requirements your authorization server must meet, including redirect URIs and token refresh
* [Enterprise Managed Auth](/docs/connectors/building/enterprise-managed-auth): let Claude answer the same `401` with a silent token exchange for organizations that set up auto-connect for your connector
* [Test your connector](/docs/connectors/building/testing): expose the server through a tunnel and add it as a custom connector
* [Troubleshoot your connector](/docs/connectors/building/troubleshooting): diagnose discovery and authorization failures