# Manage your directory listing
Source: https://claude.com/docs/connectors/building/managing-your-listing

Track submissions, monitor server health and usage metrics, and edit your directory listing

Organizations that submit a connector to the [directory](/docs/connectors/directory) get a submissions dashboard in the developer portal at [claude.ai/directory/manage](https://claude.ai/directory/manage). This page is for connector authors who have already [submitted a connector](/docs/connectors/building/submission). Use the dashboard to [track a submission through review](#track-submission-status), [monitor your published server's health and usage](#server-health-and-usage-metrics), and [edit your listing](#edit-your-listing).

> [!NOTE]
>
> This page covers directory-listed remote MCP servers. The dashboard shows only your own organization's submissions. Custom connectors and local servers packaged as desktop extensions don't appear here.

## Access the dashboard

The dashboard requires the same access as submitting a connector. [Who can submit to the directory](/docs/directory/publish#confirm-you-can-submit-to-the-directory) lists the plan and role requirements. That access covers everything on this page: viewing submissions, metrics, and reviewer feedback, as well as editing and submitting listings.

## Track submission status

The dashboard lists each of your organization's submissions with its current status. [Track your submission](/docs/directory/submission-status#mcp-connector-statuses) says what each status means and who acts next. Open a submission to see its full details and any reviewer feedback. When Anthropic requests changes, the feedback appears on the submission's detail page, where you address it and resubmit.

A published connector is listed with the **Community** label by default. [Connector verification](/docs/connectors/verification#list-your-own-connector) explains how a listing becomes Verified.

## Server health and usage metrics

Once your server is published, its **Overview** and **Usage** tabs in the developer portal show a health badge, topline usage numbers, an error breakdown, and usage by product and by tool.

> [!NOTE]
>
> Metrics are in beta. They're computed daily from directory usage and can lag by up to 24 hours. Time windows with fewer than 5 calls, per-tool rows with fewer than 5 calls, and per-product rows with fewer than 50 calls are omitted.
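
If a row you expect is missing, check it against these thresholds first. The following is a minimal sketch of the omission rule, assuming a row with exactly the threshold count is kept (the note omits only rows with *fewer* calls). The `visible_rows` helper, the row kinds, and the sample counts are hypothetical.

```python
# Minimum call counts from the beta note; the keys are hypothetical labels.
MIN_CALLS = {"window": 5, "tool": 5, "product": 50}


def visible_rows(kind: str, calls_by_row: dict[str, int]) -> dict[str, int]:
    """Hypothetical helper: keep rows whose call count reaches the threshold."""
    threshold = MIN_CALLS[kind]
    return {name: calls for name, calls in calls_by_row.items() if calls >= threshold}


# Made-up counts: the 49-call row falls just under the per-product threshold.
print(visible_rows("product", {"claude.ai": 1200, "Claude Code": 50, "Cowork": 49}))
# {'claude.ai': 1200, 'Claude Code': 50}
```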

### Review what the metrics cover

All of the metrics on this page measure traffic from Claude: claude.ai, Claude Desktop, Claude Code, and other Claude surfaces. Connections that people make to your server from other MCP clients, and local servers that run on a user's own machine, aren't visible to Anthropic and aren't counted. Your own server logs can therefore show activity that this page doesn't.

Tool call totals, error rates, and latency are measured at Anthropic's HTTP connector proxy. The **Used a tool** count and directory rank are measured from the MCP message stream, which covers both the HTTP and legacy WebSocket transports. If users reach your server only over the legacy WebSocket transport, you'll still see the **Used a tool** count and a directory rank, but no tool call totals, error rates, or latency data.
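
One way to picture this split is as a lookup from each metric to the transports that feed it. This sketch only restates the rules above; the metric keys, transport labels, and `available_metrics` function are hypothetical names, not part of any Anthropic API.

```python
# Hypothetical labels. Proxy-based metrics see HTTP only; message-stream
# metrics see both HTTP and the legacy WebSocket transport.
METRIC_TRANSPORTS = {
    "tool_calls": {"http"},
    "error_rate": {"http"},
    "latency": {"http"},
    "used_a_tool": {"http", "websocket"},
    "directory_rank": {"http", "websocket"},
}


def available_metrics(transports_in_use: set[str]) -> list[str]:
    """Return the metrics fed by at least one transport your users connect over."""
    return sorted(
        metric
        for metric, sources in METRIC_TRANSPORTS.items()
        if sources & transports_in_use
    )


print(available_metrics({"websocket"}))
# ['directory_rank', 'used_a_tool']
```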

### Health

The health badge summarizes your server's recent reliability as one of these statuses:

| Status | Meaning |
| - | - |
| **Healthy** | Request errors are 2% or less of tool calls in the last 30 days |
| **Worth a look** | Request errors are above 2% and at most 5% of tool calls in the last 30 days |
| **Degraded** | Request errors are above 5% of tool calls in the last 30 days |
| **Not enough data** | Request errors haven't been measured yet; metrics update daily |
| **Not live** | The server isn't published yet; health appears after publication |

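Request errors include tool calls rejected for authentication problems and exclude errors a tool returns in its own result. The **Error rate (30d)** card does the opposite on both counts, so the badge and that card can disagree.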
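
To estimate which badge your own numbers would earn, you can apply the thresholds from the table. This is a minimal sketch. The function, its parameters, and the sample counts are hypothetical.

```python
def health_status(
    published: bool,
    measured: bool,
    tool_calls: int,
    request_failures: int,
    auth_rejections: int,
) -> str:
    """Hypothetical helper: map 30-day counts to a health badge."""
    if not published:
        return "Not live"
    if not measured:  # Request errors haven't been measured yet.
        return "Not enough data"
    # Authentication rejections count here; tool results with isError do not.
    request_errors = request_failures + auth_rejections
    # Compare integers so a rate of exactly 2% or 5% isn't affected by rounding.
    if request_errors * 100 > tool_calls * 5:
        return "Degraded"
    if request_errors * 100 > tool_calls * 2:
        return "Worth a look"
    return "Healthy"


# Made-up counts: 15 failures plus 10 auth rejections is 2.5% of 1,000 calls.
print(health_status(True, True, tool_calls=1000, request_failures=15, auth_rejections=10))
# Worth a look
```

In this example the failures alone are only 1.5% of calls; the authentication rejections are what push the server past the 2% line.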

### Topline metrics

The topline metric cards summarize your server's reach, usage, and reliability over the last 30 days:

* **Directory rank**: your position among published directory servers, ranked from highest to lowest by the number of distinct Claude accounts that sent your server any MCP message in the last 30 days. Every MCP message counts, including `initialize` and `tools/list`, and so do accounts whose connection attempt never finished authenticating. That makes this a broader population than the **Used a tool** card counts. A **Trending** tag marks servers in the top 10 by recent growth in that same message-based count
* **Used a tool**: the number of distinct Claude accounts that made at least one tool call (`tools/call`) to your server in the last 30 days. Accounts that only attempted to connect, or connected and browsed your tools without calling one, aren't counted. This card was renamed and now counts only accounts that actually used your tools, so its number is usually much smaller than the one the card showed under its old name
* **Tool calls (30d)**: the number of `tools/call` requests Anthropic received for your server in the last 30 days. Protocol messages such as `initialize` and `tools/list` aren't counted here. This is a count of requests, not of users, so retries are included, as are requests that were turned away for authentication problems
* **Error rate (30d)**: the fraction of those tool calls that either failed at the request level (for example, with a 5xx response or a timeout) or returned an MCP tool result with `isError: true`. Tool-call requests turned away for authentication problems aren't counted as errors, but they are included in the total that the rate is measured against. The card also lists the most common error types
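
The four definitions differ mainly in which messages they filter and whether they count accounts or requests. The sketch below applies them to a made-up 30-day message log. The `Message` record, its outcome labels, and `topline` are hypothetical.

```python
from dataclasses import dataclass


@dataclass(frozen=True)
class Message:
    """Hypothetical log record for one MCP message."""

    account: str
    method: str
    outcome: str = "ok"  # "ok", "tool_error", "request_error", or "auth_rejected"


def topline(messages: list[Message]) -> dict:
    calls = [m for m in messages if m.method == "tools/call"]
    # Auth rejections stay in the denominator but not in the numerator.
    errors = sum(m.outcome in ("tool_error", "request_error") for m in calls)
    return {
        # The count behind directory rank: any message, by distinct account.
        "rank_accounts": len({m.account for m in messages}),
        # Distinct accounts that made at least one tools/call.
        "used_a_tool": len({m.account for m in calls}),
        "tool_calls": len(calls),
        "error_rate": errors / len(calls) if calls else None,
    }


sample = [
    Message("a", "initialize"),
    Message("a", "tools/call"),
    Message("a", "tools/call", "request_error"),
    Message("b", "tools/call", "tool_error"),
    Message("b", "tools/call", "auth_rejected"),
    Message("c", "tools/list"),
]
print(topline(sample))
# {'rank_accounts': 3, 'used_a_tool': 2, 'tool_calls': 4, 'error_rate': 0.5}
```

Account `c` only listed tools, so it helps the rank but doesn't appear in **Used a tool**.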

### Error breakdown

A table breaks errors out over 1-day, 7-day, and 30-day windows: total calls, overall error rate, tool versus request error rates, HTTP 4xx and 5xx rates, and the top error types in each window.
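
To build a comparable table from your own logs, you could compute one row per window. This sketch counts authentication rejections as request errors, as in the **Health** section, and leaves them out of the overall error rate, as on the **Error rate (30d)** card. It expects your logs to flag authentication rejections and to record timeouts with a 5xx status. The `Call` record, `breakdown`, and the sample calls are hypothetical.

```python
from collections import Counter
from dataclasses import dataclass
from typing import Optional


@dataclass(frozen=True)
class Call:
    """Hypothetical log record for one tools/call request."""

    age_days: float
    status: int
    is_error: bool = False  # True when the tool result had isError: true.
    auth_rejected: bool = False  # True when the call was turned away for authentication problems.


def breakdown(calls: list[Call], days: int) -> Optional[dict]:
    window = [c for c in calls if c.age_days <= days]
    total = len(window)
    if total < 5:  # Windows with fewer than 5 calls are omitted.
        return None
    request = [c for c in window if c.status >= 400]
    failed = [c for c in request if not c.auth_rejected]
    tool = [c for c in window if c.status < 400 and c.is_error]
    types = Counter(f"HTTP {c.status}" for c in failed)
    types.update("isError" for _ in tool)
    return {
        "calls": total,
        "error_rate": (len(failed) + len(tool)) / total,
        "tool_rate": len(tool) / total,
        "request_rate": len(request) / total,
        "http_4xx": sum(400 <= c.status < 500 for c in window) / total,
        "http_5xx": sum(c.status >= 500 for c in window) / total,
        "top_errors": types.most_common(3),
    }


sample = [Call(0.5, 200), Call(0.5, 500), Call(3, 200), Call(3, 200, True), Call(3, 401, auth_rejected=True)]
sample += [Call(20, 200)] * 5
for days in (1, 7, 30):
    print(days, breakdown(sample, days))
```

With this sample, the 1-day window holds only two calls and is dropped.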

### Usage by product

A per-product table shows 7-day calls, error rate, and p50/p95/p99 latency, broken down by the Claude product the calls came from, such as claude.ai, Claude Desktop, Claude Code, and Cowork. Only a fixed set of Claude surfaces is shown, and Anthropic's own internal monitoring traffic is excluded.
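
A p95 latency is roughly the time within which 95% of calls finished. This page doesn't say which percentile method the dashboard uses, so the sketch below uses the nearest-rank method as a stand-in; other methods can give slightly different values on small samples. The function names and latencies are hypothetical.

```python
import math


def nearest_rank(values: list[int], p: int) -> int:
    """Smallest value such that at least p percent of values are <= it."""
    ordered = sorted(values)
    return ordered[math.ceil(p * len(ordered) / 100) - 1]


def latency_rows(latencies_ms: dict[str, list[int]]) -> dict[str, dict[str, int]]:
    """Hypothetical helper: one row per product with at least 50 calls."""
    return {
        product: {
            "calls": len(values),
            **{f"p{p}": nearest_rank(values, p) for p in (50, 95, 99)},
        }
        for product, values in latencies_ms.items()
        if len(values) >= 50
    }


# Made-up latencies in milliseconds; the 49-call product is omitted.
sample = {"claude.ai": list(range(1, 101)), "Claude Code": [120] * 49}
print(latency_rows(sample))
# {'claude.ai': {'calls': 100, 'p50': 50, 'p95': 95, 'p99': 99}}
```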

Because the per-product table covers a shorter window, drops low-volume rows, shows only a fixed set of Claude surfaces, and excludes internal monitoring traffic, its call counts won't add up to the 30-day **Tool calls** total.
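
A small worked example shows how far the two numbers can drift apart. All counts below are made up, and the `other-surface` and `internal-monitoring` labels are hypothetical.

```python
from collections import Counter

# Hypothetical labels for traffic the per-product table leaves out.
NOT_SHOWN = {"other-surface", "internal-monitoring"}

# Hypothetical batches of (source, age in days, number of calls).
batches = [
    ("claude.ai", 2, 400),
    ("claude.ai", 20, 900),          # Outside the 7-day window.
    ("Cowork", 3, 30),               # Below the 50-call row threshold.
    ("other-surface", 1, 80),        # Not in the fixed set of surfaces.
    ("internal-monitoring", 1, 60),  # Excluded from the per-product table.
]

total_30d = sum(calls for _, age, calls in batches if age <= 30)

per_product = Counter()
for source, age, calls in batches:
    if age <= 7 and source not in NOT_SHOWN:
        per_product[source] += calls
table = {product: calls for product, calls in per_product.items() if calls >= 50}

print(total_30d, table)
# 1470 {'claude.ai': 400}
```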

A high error rate on a single product may reflect a client-side issue on Anthropic's end rather than a problem with your server.

### Usage by tool

A per-tool table shows 7-day calls, the overall error rate, and the tool-result error rate for your top 15 tools by call volume.
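
A minimal sketch that builds similar rows from your own logs, counting errors the way the **Error rate (30d)** card does; `tool_rows`, the outcome labels, and the tool names are hypothetical.

```python
from collections import Counter


def tool_rows(calls: list[tuple[str, str]], limit: int = 15) -> list[dict]:
    """Hypothetical helper: calls holds 7 days of (tool name, outcome) pairs."""
    totals = Counter(tool for tool, _ in calls)
    tool_errors = Counter(t for t, outcome in calls if outcome == "tool_error")
    request_errors = Counter(t for t, outcome in calls if outcome == "request_error")
    return [
        {
            "tool": tool,
            "calls": n,
            # This helper adds tool-result errors and request errors.
            "error_rate": (tool_errors[tool] + request_errors[tool]) / n,
            "tool_error_rate": tool_errors[tool] / n,
        }
        for tool, n in totals.most_common(limit)
        if n >= 5  # Per-tool rows with fewer than 5 calls are omitted.
    ]


sample = [("search", "ok")] * 8
sample += [("search", "tool_error"), ("search", "request_error")]
sample += [("fetch", "ok")] * 4
print(tool_rows(sample))
# [{'tool': 'search', 'calls': 10, 'error_rate': 0.2, 'tool_error_rate': 0.1}]
```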

## Edit your listing

Edit a published listing from its submission detail page in the dashboard. You can change these fields yourself:

* **Listing metadata**: tagline, description, categories, tool and prompt names, documentation and privacy policy links, support contact, and icon
* **Company details**: company name and website
* **Display name**: editable, but changing the name of a published server affects existing users and requires re-review

Save your edits as you go, then submit them for review. Submitted changes show as pending until a reviewer approves them, and you can discard pending changes before they're approved.

You can't edit the URL slug. It's permanent after publication because it determines your listing URL.

To change how users sign in, including the OAuth client ID and secret that Anthropic holds, go to **Connection & authentication** on the listing's submission detail page and click **Edit authentication** or **Author authentication**, whichever the section shows. [Enter your OAuth client in the developer portal](/docs/connectors/building/authentication#enter-your-oauth-client-in-the-developer-portal) covers the client fields.

To add or remove the hosts that your connector uses for file uploads and downloads, open your connector and go to **File hosts** on the **Settings** tab. [Request approval for your hosts](/docs/connectors/building/files#request-approval-for-your-hosts) covers the steps and what Anthropic approves.

For other edits or escalations, email `mcp-review@anthropic.com`.

## Next steps

* [After publishing](/docs/connectors/building/after-publishing): release updates to your server, and delist
* [Connector verification](/docs/connectors/verification#list-your-own-connector): see how a Community listing becomes Verified
* [Troubleshoot your connector](/docs/connectors/building/troubleshooting): diagnose the errors behind a degraded health badge or high error rate