# Model Context Protocol (MCP)
Source: https://claude.com/docs/connectors/building/mcp

Get oriented to the Model Context Protocol, the open standard behind Claude's connectors: local and remote servers, tools, resources, and prompts.

The Model Context Protocol (MCP) is an open standard, created by Anthropic, that lets AI applications connect to tools and data sources. When you build an MCP server and someone adds it to Claude, they see it as a [connector](/docs/connectors/getting-started).

This page is a short orientation for developers who are new to MCP. The [MCP documentation](https://modelcontextprotocol.io/docs) is the source of truth for building MCP servers, and [Build an MCP server for Claude](/docs/connectors/building/index) lists what Claude's client supports once you're ready to build.

## Understand what MCP provides

MCP gives AI assistants like Claude a standardized way to do the following:

* Connect to external tools and services
* Access data such as files, documents, and records
* Perform actions on behalf of users
* Maintain security and user control

## Understand how MCP servers work

An MCP server runs either on the user's device or on a host reachable over the internet, and it exposes tools, resources, and prompts to Claude.

### Local and remote servers

Where the server runs determines which integrations it suits.

| Type | Description | Use case |
| - | - | - |
| Local MCP | Runs on the user's device | Desktop integrations, local tools |
| Remote MCP | Hosted on the internet | Web services, cloud applications |
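
Both types exchange the same JSON-RPC 2.0 messages and differ mainly in how those messages travel. The following minimal sketch assumes the local server uses MCP's stdio transport and the remote server uses its Streamable HTTP transport with a bearer token. The helper names, URL, and token are hypothetical, and the sketch only builds the messages: it sends nothing.

```python
import json
import urllib.request

# A JSON-RPC 2.0 request that asks a server to list its tools.
message = {"jsonrpc": "2.0", "id": 1, "method": "tools/list"}


def frame_for_stdio(msg: dict) -> bytes:
    """Hypothetical helper: encode one message per line for a local server's stdin."""
    # json.dumps escapes newlines inside strings, so the only raw newline
    # in the output is the delimiter appended here.
    return (json.dumps(msg) + "\n").encode("utf-8")


def frame_for_http(msg: dict, url: str, token: str) -> urllib.request.Request:
    """Hypothetical helper: build (but don't send) a POST for a remote server."""
    return urllib.request.Request(
        url,
        data=json.dumps(msg).encode("utf-8"),
        headers={
            "Content-Type": "application/json",
            # The server can reply with plain JSON or with an event stream.
            "Accept": "application/json, text/event-stream",
            # Assumption: the remote server expects a bearer token.
            "Authorization": f"Bearer {token}",
        },
        method="POST",
    )


stdio_line = frame_for_stdio(message)
# Placeholder URL and token, for illustration only.
http_request = frame_for_http(message, "https://mcp.example.com/mcp", "placeholder-token")
```

In practice, an MCP SDK handles this framing for you.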

### Tools, resources, and prompts

A server exposes its capabilities to Claude as tools, resources, and prompts:

* **Tools**: actions Claude can perform, such as search, create, and modify
* **Resources**: data Claude can access, such as files, documents, and records
* **Prompts**: predefined, reusable message templates for specific tasks
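
To show how the three differ, here is a rough sketch of a request handler for an imaginary notes server. The methods `tools/call`, `resources/read`, and `prompts/get` come from the MCP specification. The `handle` function, the `search_notes` tool, the `summarize_note` prompt, and the `notes://` URI are hypothetical, and input validation and error handling are simplified.

```python
# Hypothetical in-memory data for an imaginary notes server.
NOTES = {"notes://welcome": "Welcome to the notes server."}


def handle(request: dict) -> dict:
    """Hypothetical handler: answer one JSON-RPC request."""
    method = request["method"]
    params = request.get("params", {})

    if method == "tools/call" and params.get("name") == "search_notes":
        # Tool: perform an action and return its output.
        query = params["arguments"]["query"].lower()
        hits = [uri for uri, text in NOTES.items() if query in text.lower()]
        result = {"content": [{"type": "text", "text": "\n".join(hits)}]}
    elif method == "resources/read" and params.get("uri") in NOTES:
        # Resource: return the data identified by a URI.
        uri = params["uri"]
        result = {"contents": [{"uri": uri, "mimeType": "text/plain", "text": NOTES[uri]}]}
    elif method == "prompts/get" and params.get("name") == "summarize_note":
        # Prompt: fill in a template and return ready-to-use messages.
        text = f"Summarize this note:\n{NOTES[params['arguments']['uri']]}"
        result = {"messages": [{"role": "user", "content": {"type": "text", "text": text}}]}
    else:
        # Simplified: generic JSON-RPC codes for invalid params or an unknown method.
        if method in ("tools/call", "resources/read", "prompts/get"):
            error = {"code": -32602, "message": "Invalid params"}
        else:
            error = {"code": -32601, "message": "Method not found"}
        return {"jsonrpc": "2.0", "id": request["id"], "error": error}

    return {"jsonrpc": "2.0", "id": request["id"], "result": result}


# Call the hypothetical search tool.
response = handle({
    "jsonrpc": "2.0",
    "id": 1,
    "method": "tools/call",
    "params": {"name": "search_notes", "arguments": {"query": "welcome"}},
})
```

A real server also answers `tools/list`, `resources/list`, and `prompts/list` so that a client can discover what it offers.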

## Security model

Users stay in control of each connector, and every tool declares whether it can change data.

### User control

Each person who uses your connector keeps these controls:

* They authenticate each connector individually
* Their permissions mirror their access on the external service
* They can disconnect at any time
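
One way to picture these controls is a credential stored per user and per connector. This toy sketch illustrates the model only and doesn't describe how Claude stores credentials. The `ConnectorGrants` class, its methods, and the user, connector, and token values are all hypothetical.

```python
class ConnectorGrants:
    """Hypothetical in-memory store with one token per (user, connector) pair."""

    def __init__(self) -> None:
        self._tokens: dict[tuple[str, str], str] = {}

    def connect(self, user: str, connector: str, token: str) -> None:
        # Each connector is authenticated individually, so it gets its own entry.
        self._tokens[(user, connector)] = token

    def disconnect(self, user: str, connector: str) -> None:
        # Removes only this entry; the user's other connectors keep working.
        self._tokens.pop((user, connector), None)

    def token_for(self, user: str, connector: str) -> str:
        # Assumption: calls carry the user's own token, so the external service
        # applies the permissions that user already has there.
        try:
            return self._tokens[(user, connector)]
        except KeyError:
            raise PermissionError(f"{user} has not connected {connector}") from None


# Placeholder names and tokens, for illustration only.
grants = ConnectorGrants()
grants.connect("ada", "notes", "token-1")
grants.connect("ada", "calendar", "token-2")
grants.disconnect("ada", "calendar")
```

Keying on both the user and the connector means no one inherits another person's access, and disconnecting one connector leaves the rest untouched.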

### Tool hints

Every tool your connector exposes must declare both of these boolean annotations:

* [`readOnlyHint`](https://modelcontextprotocol.io/specification/latest/schema#toolannotations-readonlyhint): `true` when the tool only reads data
* [`destructiveHint`](https://modelcontextprotocol.io/specification/latest/schema#toolannotations-destructivehint): `true` when the tool can modify or delete existing data, `false` when it only adds data

Claude and users read these hints to understand what actions a tool can take.
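
As a minimal sketch, the following tool definitions set both hints in the `annotations` field, and a small check reports any tool that leaves one out. The tool names, their input schemas, and the `missing_hints` helper are hypothetical.

```python
REQUIRED_HINTS = ("readOnlyHint", "destructiveHint")

# Hypothetical tool definitions, shaped like entries in a tools/list result.
TOOLS = [
    {
        "name": "search_notes",
        "description": "Search notes by keyword.",
        "inputSchema": {"type": "object", "properties": {"query": {"type": "string"}}},
        # Only reads data.
        "annotations": {"readOnlyHint": True, "destructiveHint": False},
    },
    {
        "name": "create_note",
        "description": "Create a new note.",
        "inputSchema": {"type": "object", "properties": {"text": {"type": "string"}}},
        # Writes data, but only adds to it.
        "annotations": {"readOnlyHint": False, "destructiveHint": False},
    },
    {
        "name": "delete_note",
        "description": "Delete an existing note.",
        "inputSchema": {"type": "object", "properties": {"uri": {"type": "string"}}},
        # Removes existing data.
        "annotations": {"readOnlyHint": False, "destructiveHint": True},
    },
]


def missing_hints(tool: dict) -> list[str]:
    """Hypothetical check: list required hints that are absent or not booleans."""
    annotations = tool.get("annotations", {})
    return [h for h in REQUIRED_HINTS if not isinstance(annotations.get(h), bool)]


# Names of tools that fail the check.
incomplete = [tool["name"] for tool in TOOLS if missing_hints(tool)]
```

The hints describe a tool's behavior but don't enforce it, so your server still needs its own permission checks.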

## Build with MCP

Treat the [MCP documentation](https://modelcontextprotocol.io/docs) as your primary reference, and start from these resources:

* Open specification at [modelcontextprotocol.io](https://modelcontextprotocol.io)
* [TypeScript SDK](https://github.com/modelcontextprotocol/typescript-sdk) and [Python SDK](https://github.com/modelcontextprotocol/python-sdk)
* Cloudflare's support for hosting remote MCP servers with OAuth

Organizations can [submit MCP servers](/docs/connectors/building/submission) to the Connectors Directory for broader availability.

## Next steps

* [Build an MCP server for Claude](/docs/connectors/building/index): the transports, authentication, protocol features, and limits Claude's client supports
* [Authentication for connectors](/docs/connectors/building/authentication): OAuth requirements and supported auth types
* [MCP in Claude Code](https://code.claude.com/docs/en/mcp): connect MCP servers to Claude Code from the command line
* [Submitting to the Connectors Directory](/docs/connectors/building/submission): review requirements and submit your connector