# Build a desktop extension with MCPB
Source: https://claude.com/docs/connectors/building/mcpb

Package a local MCP server as a single-click .mcpb install for Claude Desktop: when to build one, the CLI quickstart, manifest.json, and how users install it.

An MCP Bundle (`.mcpb`) is a zip archive containing a local MCP server and a `manifest.json`, which Claude Desktop installs in a single click the way a browser installs an extension. The server runs on the user's machine over stdio, so it can reach local files, locally installed tools, and systems behind the user's firewall without any cloud infrastructure.
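As a rough sketch, the contents of a Node.js bundle might look like this. The page specifies only `manifest.json` and the optional `icon.png`. The bundle name, the `server/index.js` path, and the remaining layout are assumptions for illustration.

```text
example-word-count.mcpb   # hypothetical name; a zip archive
├── manifest.json         # required metadata
├── icon.png              # optional icon
├── package.json          # assumed: Node.js package metadata
├── server/
│   └── index.js          # assumed entry point for the stdio MCP server
└── node_modules/         # assumed: dependencies shipped inside the bundle
```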

This page is for developers packaging a local MCP server for Claude Desktop, whether for internal use or private distribution. It covers when to choose MCPB over a remote server, building and packing the bundle, the manifest, and how users install the result.

For a directory listing, build a remote MCP server, which reaches people on every surface, or include the local server in a plugin, as [Decide what to include in your plugin](/docs/connectors/building/what-to-build) explains.

> [!NOTE]
>
> * If you're building a remote server, see [Build an MCP server for Claude](/docs/connectors/building/index)
> * If you're deploying desktop extensions across a Team or Enterprise organization, see [Manage desktop extensions for your organization](/docs/connectors/custom/desktop-extensions-admin)

## Decide when to build an MCPB

An MCPB has these characteristics:

* Runs locally on the user's machine
* Communicates via stdio transport
* Bundles all dependencies
* Works offline
* Requires no OAuth

Because an MCPB runs on the user's machine and communicates over stdio, it can reach local and internal resources. A remote connector runs on your servers, communicates over HTTPS, and is accessed through Anthropic's infrastructure. Organizations commonly build MCPBs to proxy internal MCP servers securely, to provide access to internal documentation, and to connect development tools while preserving their security architecture.
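To show what stdio transport means in practice, here is a minimal sketch with no dependencies, assuming MCP's stdio framing of one JSON-RPC 2.0 message per line. It answers only `ping` and skips the initialization handshake, so it isn't a working MCP server. The `handleLine` and `serve` helpers are hypothetical, and the MCP SDK normally handles this layer for you.

```javascript
const readline = require("node:readline");

// Serialize a JSON-RPC error reply.
function errorReply(id, code, message) {
  return JSON.stringify({ jsonrpc: "2.0", id, error: { code, message } });
}

// Hypothetical helper: map one incoming line to one reply line, or null for no reply.
function handleLine(line) {
  let message;
  try {
    message = JSON.parse(line);
  } catch {
    return errorReply(null, -32700, "Parse error");
  }
  if (message === null || typeof message !== "object") {
    return errorReply(null, -32600, "Invalid Request");
  }
  // Notifications have no id and responses have no method; neither gets a reply.
  if (message.id === undefined || message.method === undefined) {
    return null;
  }
  if (message.method === "ping") {
    return JSON.stringify({ jsonrpc: "2.0", id: message.id, result: {} });
  }
  return errorReply(message.id, -32601, "Method not found");
}

// Hypothetical helper: read lines from input and write each reply on its own line.
function serve(input, output) {
  const lines = readline.createInterface({ input });
  lines.on("line", (line) => {
    if (line.trim() === "") return;
    const reply = handleLine(line);
    if (reply !== null) output.write(reply + "\n");
  });
}

module.exports = { handleLine, serve };
```

With `serve(process.stdin, process.stdout)` running, the line `{"jsonrpc":"2.0","id":1,"method":"ping"}` produces `{"jsonrpc":"2.0","id":1,"result":{}}`. Because stdout carries protocol messages, send logs to stderr instead.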

See the [MCPB repository](https://github.com/modelcontextprotocol/mcpb) for the complete specification and the [Desktop Extensions blog post](https://www.anthropic.com/engineering/desktop-extensions) for an architecture overview.

### Choose between MCPB and a remote connector

The table lists the needs that point to each option.

| Choose MCPB when you need | Choose a remote connector when you need |
| - | - |
| Access to systems behind your firewall, such as your issue tracker, internal wikis, and private databases | Cloud services and public APIs with centralized infrastructure |
| Authentication via existing SSO and browser sessions, with no token management | OAuth flows with server-side token management |
| Zero-trust compliance inside corporate network boundaries | Distribution across Claude on web, mobile, and desktop |
| Direct filesystem access for code editing and Git operations | Centralized updates pushed to all users |
| Integration with locally installed tools, such as Docker, IDEs, and databases | Public-facing integrations used by multiple organizations |
| Hardware integration and desktop application control | |
| Privacy-sensitive operations that should not leave the user's machine | |
| One-click install with the bundled Node.js runtime and no dependencies for users to manage | |
| Deployment without cloud infrastructure, VPN configuration, or firewall rules | |
| Organization-level admin controls, such as custom uploads and allowlists | |
| Full control over authentication, authorization, and audit logs | |

## Build the bundle

You write a stdio MCP server, generate a manifest with the MCPB CLI, and pack both into a `.mcpb` file. Choose the language and target platforms before you start.

### Choose a language

Node.js is strongly recommended because it:

* Is included with Claude Desktop on macOS and Windows, so users need no separate runtime
* Offers the best compatibility and reliability with Claude Desktop
* Has extensive MCP SDK support

### Platform support

Claude Desktop runs on macOS (`darwin`) and Windows (`win32`). Specify supported platforms in the `compatibility` section of your `manifest.json`. Test on both platforms even if you primarily develop on one.
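A minimal sketch of that section for a Node.js server that supports both platforms follows. The `platforms` and `runtimes` field names are assumed from the manifest spec, and the Node.js version range is a placeholder to replace with the range you test against.

```json
{
  "compatibility": {
    "platforms": ["darwin", "win32"],
    "runtimes": {
      "node": ">=18.0.0"
    }
  }
}
```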

See the [manifest spec compatibility section](https://github.com/modelcontextprotocol/mcpb/blob/main/MANIFEST.md#compatibility) for platform and runtime requirement details.

### Create and pack the bundle

The MCPB CLI generates the manifest and packs the bundle.

**1. Install the MCPB CLI**

```bash
npm install -g @anthropic-ai/mcpb
```

**2. Create your MCP server**

Build a stdio MCP server using the [MCP SDK](https://www.npmjs.com/package/@modelcontextprotocol/sdk).
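The following is a minimal sketch of a server with one tool, assuming the 1.x `McpServer` and `StdioServerTransport` API and that you've run `npm install @modelcontextprotocol/sdk zod`. The server name, the `count_words` tool, the helper functions, and the file paths are hypothetical. Check the SDK documentation for the version you install.

```javascript
// server/app.js (hypothetical path)

// Hypothetical tool logic, kept free of SDK imports so it can be tested on its own.
function countWords(text) {
  return text.split(/\s+/).filter(Boolean).length;
}

async function startServer() {
  // Assumes the 1.x SDK module paths; loaded here so countWords needs no dependencies.
  const { McpServer } = await import("@modelcontextprotocol/sdk/server/mcp.js");
  const { StdioServerTransport } = await import("@modelcontextprotocol/sdk/server/stdio.js");
  const { z } = await import("zod");

  const server = new McpServer({ name: "example-word-count", version: "0.1.0" });

  // Register one tool that takes a string and returns the word count as text.
  server.registerTool(
    "count_words",
    {
      description: "Count the words in a piece of text",
      inputSchema: { text: z.string() },
    },
    async ({ text }) => ({
      content: [{ type: "text", text: String(countWords(text)) }],
    })
  );

  // stdout carries protocol messages, so the status message goes to stderr.
  await server.connect(new StdioServerTransport());
  console.error("example-word-count is running on stdio");
}

module.exports = { countWords, startServer };
```

The entry point, for example `server/index.js`, can then be a single line: `require("./app").startServer();`.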

**3. Generate the manifest**

Run this command in your server's directory to create `manifest.json`.

```bash
mcpb init
```

**4. Pack the bundle**

Run this command in the directory that contains `manifest.json` to produce the `.mcpb` file.

```bash
mcpb pack
```
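Because a bundle ships its own dependencies, you may want to install them and check the manifest before packing. This sketch assumes a Node.js project with a `package-lock.json`, an `unzip` command on your path, and the `mcpb validate` command and `mcpb pack` arguments described in the CLI documentation. The `build_bundle` function is hypothetical.

```bash
# Hypothetical helper: run from the bundle root; stops at the first failing step.
build_bundle() {
  local output="$1"
  # Reinstall node_modules without dev dependencies, validate the manifest,
  # pack the current directory, then list the contents of the zip archive.
  npm ci --omit=dev &&
    mcpb validate manifest.json &&
    mcpb pack . "$output" &&
    unzip -l "$output"
}
```

For example, `build_bundle ../example-word-count.mcpb` writes the bundle outside the directory being packed. Check the listing for `manifest.json` and your server's dependencies, and for any files you didn't mean to ship.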

**5. Install and test in Claude Desktop**

Double-click the generated `.mcpb` file.

For detailed implementation guidance, see the [MCPB repository](https://github.com/modelcontextprotocol/mcpb), the [examples directory](https://github.com/modelcontextprotocol/mcpb/tree/main/examples) (which includes a Hello World example), and the [README "For Bundle Developers" section](https://github.com/modelcontextprotocol/mcpb/blob/main/README.md).

> [!WARNING]
>
> Before distributing your MCPB, review the testing and best-practices guidance in the MCPB README.

## Configure manifest.json

Every MCPB requires a `manifest.json` file, which describes what the bundle does, how to run it, which tools it provides, and what configuration it needs. These references document it:

| Reference | Contents |
| - | - |
| [MCPB Manifest Spec](https://github.com/modelcontextprotocol/mcpb/blob/main/MANIFEST.md) | Full schema with all fields |
| [Example manifests](https://github.com/modelcontextprotocol/mcpb/tree/main/examples) | Real-world implementations |
| [CLI documentation](https://github.com/modelcontextprotocol/mcpb/blob/main/CLI.md) | Command reference |
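Here is a minimal sketch of a manifest for a Node.js server. The extension name, author, paths, and tool are hypothetical.

```json
{
  "manifest_version": "0.4",
  "name": "example-word-count",
  "version": "0.1.0",
  "description": "Hypothetical extension that counts words",
  "author": {
    "name": "Example Author"
  },
  "server": {
    "type": "node",
    "entry_point": "server/index.js",
    "mcp_config": {
      "command": "node",
      "args": ["${__dirname}/server/index.js"]
    }
  },
  "tools": [
    {
      "name": "count_words",
      "description": "Count the words in a piece of text"
    }
  ]
}
```

Building the path from `${__dirname}`, which resolves to the extension's install directory, avoids hard-coding a location that differs on each user's machine.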

### Add an icon

Icons are optional but recommended. Place `icon.png` in your bundle root and reference it in `manifest.json`. The icon must meet these requirements:

| Requirement | Value |
| - | - |
| File name | `icon.png`, or a custom path |
| Size | 512×512px recommended, 256×256px minimum |
| Format | PNG with transparency |
| Location | Bundle root or specified path |
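As one way to check the size and format rows before packing, this sketch reads the PNG header directly. The `checkIcon` and `checkIconFile` helpers and the `check-icon.js` file name are hypothetical. It checks only that the file can carry transparency, not that any pixel is transparent.

```javascript
// check-icon.js (hypothetical file name)
const fs = require("node:fs");

const PNG_SIGNATURE = Buffer.from([0x89, 0x50, 0x4e, 0x47, 0x0d, 0x0a, 0x1a, 0x0a]);
const MIN_SIZE = 256;

// Hypothetical helper: return a list of problems, empty when the icon passes.
function checkIcon(png) {
  if (png.length < 26 || !png.subarray(0, 8).equals(PNG_SIGNATURE)) {
    return ["not a PNG file"];
  }
  // The IHDR chunk stores width at byte 16, height at byte 20, and color type at byte 25.
  const width = png.readUInt32BE(16);
  const height = png.readUInt32BE(20);
  const colorType = png[25];

  const problems = [];
  if (width < MIN_SIZE || height < MIN_SIZE) {
    problems.push(`${width}x${height} is below the ${MIN_SIZE}x${MIN_SIZE} minimum`);
  }
  // Color types 4 and 6 have an alpha channel; other types need a tRNS chunk.
  // Searching the raw bytes for "tRNS" is a heuristic, not a full chunk parse.
  if (colorType !== 4 && colorType !== 6 && !png.includes("tRNS")) {
    problems.push("no transparency support");
  }
  return problems;
}

// Hypothetical helper: read a file from disk and check it.
function checkIconFile(path) {
  return checkIcon(fs.readFileSync(path));
}

module.exports = { checkIcon, checkIconFile };
```

To run it from the bundle root, use `node -e "console.log(require('./check-icon').checkIconFile('icon.png'))"`.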

You can also provide multiple icon variants for different sizes and for light and dark themes. See the [manifest spec icons section](https://github.com/modelcontextprotocol/mcpb/blob/main/MANIFEST.md#icons) for variant syntax and best practices.
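As a sketch, a manifest with a default icon plus light and dark variants might include the fragment below. The `icon`, `icons`, `src`, `size`, and `theme` field names are assumed from the manifest spec, so confirm them there. The paths under `assets/` are hypothetical.

```json
{
  "icon": "icon.png",
  "icons": [
    { "src": "assets/example-icon-light.png", "size": "512x512", "theme": "light" },
    { "src": "assets/example-icon-dark.png", "size": "512x512", "theme": "dark" }
  ]
}
```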

### User configuration

Define a `user_config` section in `manifest.json` and Claude Desktop automatically generates a settings UI for your extension. The [manifest spec user configuration section](https://github.com/modelcontextprotocol/mcpb/blob/main/MANIFEST.md#user-configuration) covers the full schema, configuration types, validation constraints, sensitive-data handling, and multi-select patterns.
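Here is a minimal sketch that asks the user for a secret and a directory, then passes both to the server as environment variables. The option fields and the `${user_config.KEY}` substitution syntax are assumed from the manifest spec. The `api_key` and `workspace` keys, the environment variable names, and the server path are hypothetical.

```json
{
  "server": {
    "type": "node",
    "entry_point": "server/index.js",
    "mcp_config": {
      "command": "node",
      "args": ["${__dirname}/server/index.js"],
      "env": {
        "EXAMPLE_API_KEY": "${user_config.api_key}",
        "EXAMPLE_WORKSPACE": "${user_config.workspace}"
      }
    }
  },
  "user_config": {
    "api_key": {
      "type": "string",
      "title": "API key",
      "description": "Hypothetical key for an internal service",
      "sensitive": true,
      "required": true
    },
    "workspace": {
      "type": "directory",
      "title": "Workspace",
      "description": "Hypothetical directory the server may read",
      "required": true
    }
  }
}
```

A Node.js server would read these values from `process.env.EXAMPLE_API_KEY` and `process.env.EXAMPLE_WORKSPACE`. Passing a secret through `env` rather than `args` keeps it out of the process's command line.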

## Distribute your MCPB

Users install the `.mcpb` file themselves in Claude Desktop. Desktop extension listings in the directory are deprecated, and the directory no longer accepts MCPB submissions. To distribute a local MCP server through the directory, include it in a [plugin](/docs/plugins/overview).

### Understand how users install your MCPB

Users can install your MCPB in any of these ways:

* Double-click the `.mcpb` file
* Drag and drop the `.mcpb` file into the Claude Desktop window
* In Claude Desktop, go to **Settings > Extensions > Advanced settings > Install Extension…** and select the `.mcpb` file

Each method opens an installation UI where the user reviews the extension's details and permissions, configures required settings, grants permissions, and completes installation. Installation is per-user, so each user installs the extension separately on their own system.

See [Install a local connector in the desktop app](/docs/connectors/custom/add-unlisted#install-a-local-connector-in-the-desktop-app) for the steps your users follow. See [Manage desktop extensions for your organization](/docs/connectors/custom/desktop-extensions-admin) for Team and Enterprise controls, such as uploads, the allowlist, and device keys.

## Get help with MCPB

* [MCPB GitHub issues](https://github.com/modelcontextprotocol/mcpb/issues): bug reports and feature requests
* [MCP specification repo](https://github.com/modelcontextprotocol/modelcontextprotocol): protocol questions
* [Claude support](https://support.claude.com/en/articles/9015913-how-to-get-support): general Claude Desktop support

## Related resources

These external references cover the MCPB format, the MCP protocol, and Claude Desktop.

### MCPB framework

* [MCPB repository](https://github.com/modelcontextprotocol/mcpb): complete specification and tools
* [MCPB Manifest Spec](https://github.com/modelcontextprotocol/mcpb/blob/main/MANIFEST.md): full manifest schema
* [MCPB CLI documentation](https://github.com/modelcontextprotocol/mcpb/blob/main/CLI.md): command reference
* [MCPB examples](https://github.com/modelcontextprotocol/mcpb/tree/main/examples): reference implementations

### MCP protocol

* [MCP specification](https://modelcontextprotocol.io/docs/getting-started/intro): protocol documentation
* [MCP quickstart](https://modelcontextprotocol.io/docs/develop/build-server): getting-started guide
* [TypeScript SDK](https://github.com/modelcontextprotocol/typescript-sdk): Node.js implementation
* [Python SDK](https://github.com/modelcontextprotocol/python-sdk): Python implementation

### Claude Desktop

* [Release notes](https://support.claude.com/en/articles/12138966-release-notes): version updates
* [Desktop Extensions blog](https://www.anthropic.com/engineering/desktop-extensions): architecture overview

## Next steps

* [Manage desktop extensions for your organization](/docs/connectors/custom/desktop-extensions-admin): upload an extension for a Team or Enterprise organization and limit which ones members install
* [Submit your plugin](/docs/plugins/submit): list a plugin that includes your local MCP server in the directory