# Build your first MCP server for Claude
Source: https://claude.com/docs/connectors/building/quickstart

Build a minimal MCP server with one tool in JavaScript, run it on your machine, and connect it to Claude Code so Claude can call your tool.

An MCP server is a program that gives Claude tools it can call. People who use Claude see it as a connector. In this quickstart you write one in about 50 lines of JavaScript with no build step: a server with a single `roll_dice` tool that runs on your machine. You then connect it to [Claude Code](https://code.claude.com/docs/en/setup), Anthropic's command-line coding tool, and watch Claude call the tool. At the end you have a working server you understand line by line, ready to grow into your own product's tools, wrap in a [plugin](/docs/plugins/quickstart), or host for people on claude.ai.

This quickstart is for developers who haven't built an MCP server before and want to see every piece working before they add authentication, hosting, and real tools.

> [!NOTE]
>
> * If you already have a server and want to know what Claude's client supports, see [Build an MCP server for Claude](/docs/connectors/building/index)
> * If your server is running and you want to try it in Claude, see [Test your connector](/docs/connectors/building/testing)
> * If you want to package skills and an existing connector rather than write a server, see [Build your first plugin](/docs/plugins/quickstart)

## Before you begin

Check that you have each of these:

* **Node.js 18 or later**: run `node --version` to check. The steps on this page were verified with Node.js 22
* **npm**: included with Node.js
* **Claude Code**: [install Claude Code](https://code.claude.com/docs/en/setup) and sign in. You use it once the server is running to connect to the server and call the tool, and `claude -p` needs a signed-in account to send the prompt
* **Two terminal windows**: one keeps the server running while you run commands in the other
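
If you'd rather script the Node.js check than read `node --version` yourself, here is a minimal sketch that compares the running major version with the minimum above. The file name `check-node.mjs` and the `meetsMinimum` helper are hypothetical and aren't part of the server:

```javascript
// check-node.mjs (hypothetical file name): checks the Node.js minimum listed on this page.
const MIN_MAJOR = 18;

// Hypothetical helper: true when a version such as "22.1.0" or "v22.1.0" meets the minimum major version.
function meetsMinimum(version, minMajor = MIN_MAJOR) {
  const major = Number.parseInt(version.replace(/^v/, ''), 10);
  return major >= minMajor; // an unparsable string gives NaN, which compares false
}

const current = process.versions.node; // the running version, without the leading "v"
console.log(
  meetsMinimum(current)
    ? `Node.js ${current} is new enough`
    : `Node.js ${current} is too old, install ${MIN_MAJOR} or later`,
);
```

Run it with `node check-node.mjs`.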

## Create the project

The project is a folder with a `package.json` and two dependencies: the [MCP TypeScript SDK](https://github.com/modelcontextprotocol/typescript-sdk), which also works from plain JavaScript, and `zod`, which you use to describe tool inputs so the SDK can publish and validate them.

**1. Make a folder for the server**

In your terminal, create a folder named `mcp-quickstart` and move into it. Every later command on this page runs from this folder:

```bash theme={null}
mkdir mcp-quickstart
cd mcp-quickstart
```

**2. Create package.json**

Create a default `package.json`, then set `"type": "module"` in it so Node.js treats the project's `.js` files as ES modules. Files ending in `.mjs`, like the server you write next, are ES modules either way:

```bash theme={null}
npm init -y
npm pkg set type=module
```

**3. Install the SDK**

Install the SDK and `zod`. You don't install a web framework separately, because the SDK depends on Express and gives you a ready-made app for it:

```bash theme={null}
npm install @modelcontextprotocol/sdk zod
```

To confirm what installed, run `npm ls --depth=0`. The output lists the two packages and their versions:

```text theme={null}
mcp-quickstart@1.0.0 /path/to/mcp-quickstart
+-- @modelcontextprotocol/sdk@1.30.1
`-- zod@4.6.5
```

This page was verified with those versions. Your install may show newer ones.
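
The three steps above leave two things in `package.json` that matter: the module type and the two dependencies. This sketch checks both, assuming `npm install` recorded the packages under `dependencies`, which is its default. The file name `check-project.mjs`, the `findProjectProblems` helper, and the `--stdin` flag are hypothetical:

```javascript
// check-project.mjs (hypothetical file name): checks the package.json built in the steps above.
const REQUIRED = ['@modelcontextprotocol/sdk', 'zod'];

// Hypothetical helper: returns a list of problems, empty when the project is set up.
function findProjectProblems(pkg) {
  const problems = [];
  if (pkg.type !== 'module') problems.push('"type" is not "module"');
  for (const name of REQUIRED) {
    // Assumption: npm saved the package under "dependencies".
    if (!pkg.dependencies?.[name]) problems.push(`missing dependency: ${name}`);
  }
  return problems;
}

// Hypothetical flag: read package.json from standard input only when asked.
if (process.argv.includes('--stdin')) {
  let text = '';
  process.stdin.setEncoding('utf8');
  process.stdin.on('data', (chunk) => { text += chunk; });
  process.stdin.on('end', () => {
    const problems = findProjectProblems(JSON.parse(text));
    console.log(problems.length === 0 ? 'project looks ready' : problems.join('\n'));
  });
}
```

In a POSIX shell, run it with `node check-project.mjs --stdin < package.json`.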

## Write the server

The whole server is one file. Create `server.mjs` in the `mcp-quickstart` folder and paste in the code below.

The highlighted lines matter most: the `McpServer` that Claude connects to, the `registerTool` call that describes `roll_dice` and its inputs, and the `/mcp` route that receives each request over Streamable HTTP.

```js server.mjs {7,10-19,31-38} theme={null}
import { McpServer } from '@modelcontextprotocol/sdk/server/mcp.js';
import { StreamableHTTPServerTransport } from '@modelcontextprotocol/sdk/server/streamableHttp.js';
import { createMcpExpressApp } from '@modelcontextprotocol/sdk/server/express.js';
import { z } from 'zod';

function buildServer() {
  const server = new McpServer({ name: 'quickstart-server', version: '1.0.0' }); // the name Claude sees

  // One tool: its name, the description Claude reads to decide when to call it, and its inputs.
  server.registerTool(
    'roll_dice',
    {
      title: 'Roll dice',
      description: 'Roll `count` dice with `sides` sides each. Returns each roll and the total.',
      inputSchema: {
        sides: z.number().int().min(2).max(100).describe('Number of sides per die (2-100)'),
        count: z.number().int().min(1).max(10).default(1).describe('How many dice to roll (1-10)'),
      },
    },
    // Runs when Claude calls the tool. The text you return is what Claude reads.
    async ({ sides, count }) => {
      const rolls = Array.from({ length: count }, () => 1 + Math.floor(Math.random() * sides));
      const total = rolls.reduce((a, b) => a + b, 0);
      return { content: [{ type: 'text', text: `Rolled ${count}d${sides}: [${rolls.join(', ')}] total=${total}` }] };
    },
  );
  return server;
}

// Streamable HTTP: every MCP message arrives as a POST to /mcp. Stateless, so each request gets a fresh server.
const app = createMcpExpressApp(); // Express app with JSON parsing and localhost protection built in
app.post('/mcp', async (req, res) => {
  const server = buildServer();
  const transport = new StreamableHTTPServerTransport({ sessionIdGenerator: undefined }); // undefined = no sessions
  res.on('close', () => { transport.close(); server.close(); });
  await server.connect(transport);
  await transport.handleRequest(req, res, req.body);
});
const notAllowed = (req, res) => res.status(405).json({ jsonrpc: '2.0', error: { code: -32000, message: 'Method not allowed.' }, id: null });
app.get('/mcp', notAllowed);
app.delete('/mcp', notAllowed);

const PORT = Number(process.env.PORT ?? 3000);
app.listen(PORT, '127.0.0.1', (err) => { // Express 5 reports a taken port here instead of throwing
  if (err) { console.error(`failed to listen on ${PORT}: ${err.message}`); process.exit(1); }
  console.log(`quickstart-server listening on http://localhost:${PORT}/mcp`);
});
```

Each part of the file has one job:

* **`McpServer`**: the object that speaks MCP. Its `name` and `version` are what a client sees when it connects
* **`registerTool`**: adds `roll_dice`. A tool is a function your server offers to Claude, and Claude decides when to call it from the `description`. The `inputSchema` tells the client that `sides` is a whole number from 2 to 100 and that `count` is optional and defaults to 1
* **The handler**: rolls the dice and returns one text block. Whatever you put in `content` is the tool result Claude reads
* **The `/mcp` route**: the SDK's Express app listens on `127.0.0.1:3000` by default, and each POST to `/mcp` is one MCP request. The server keeps no session between requests, which is the simplest design and enough for tools like this one. GET and DELETE requests to `/mcp` get a `405` reply
* **The `listen` callback**: prints the address when the server is up. If the server can't listen, for example because the port is already in use, it prints the reason and exits
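
To see what the input rules and the handler do without the SDK, this sketch restates both in plain JavaScript. It's an illustration of the rules in `inputSchema`, not how the SDK or `zod` implements them. The helpers `readInt`, `parseArgs`, and `rollDice`, their error messages, and the `random` parameter are hypothetical:

```javascript
// Hypothetical stand-in for z.number().int().min(min).max(max).
function readInt(name, value, min, max) {
  if (!Number.isInteger(value) || value < min || value > max) {
    throw new RangeError(`${name} must be a whole number from ${min} to ${max}`);
  }
  return value;
}

// Hypothetical helper with the same rules as inputSchema: sides is required, count defaults to 1.
function parseArgs({ sides, count = 1 }) {
  return { sides: readInt('sides', sides, 2, 100), count: readInt('count', count, 1, 10) };
}

// Same logic as the handler, plus a hypothetical `random` parameter so the output is repeatable.
function rollDice(args, random = Math.random) {
  const { sides, count } = parseArgs(args);
  // random() is in [0, 1), so the floor is 0..sides-1 and adding 1 gives 1..sides.
  const rolls = Array.from({ length: count }, () => 1 + Math.floor(random() * sides));
  const total = rolls.reduce((a, b) => a + b, 0);
  return { content: [{ type: 'text', text: `Rolled ${count}d${sides}: [${rolls.join(', ')}] total=${total}` }] };
}

console.log(rollDice({ sides: 20, count: 3 }, () => 0.5).content[0].text);
// Rolled 3d20: [11, 11, 11] total=33
```

Passing the random source in as a parameter lets you test a handler like this one with fixed values instead of real rolls.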

## Run and test the server

Before you involve Claude, start the server and send it MCP requests yourself with `curl`, so you know it works on its own.

**1. Start the server**

In your first terminal, from the `mcp-quickstart` folder, start the server:

```bash theme={null}
node server.mjs
```

It prints the address it's listening on and keeps running:

```text theme={null}
quickstart-server listening on http://localhost:3000/mcp
```

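Leave this terminal open. If you see `failed to listen on 3000` instead, another program is probably using the port. Stop that program and run the command again, or start the server on another port with `PORT=3001 node server.mjs` in a POSIX shell and use that port in every later URL.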
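
`server.mjs` takes its port from the `PORT` environment variable and falls back to 3000. This sketch shows how that expression resolves and adds a range check the server doesn't have. The check and the `resolvePort` and `mcpUrl` helpers are hypothetical additions:

```javascript
// Hypothetical helper: the same expression server.mjs uses, plus an added range check.
function resolvePort(env) {
  const port = Number(env.PORT ?? 3000); // ?? falls back only when PORT is unset
  if (!Number.isInteger(port) || port < 1 || port > 65535) {
    throw new RangeError(`invalid PORT: "${env.PORT}"`);
  }
  return port;
}

// Hypothetical helper: the URL that curl and Claude Code need for that port.
const mcpUrl = (env) => `http://localhost:${resolvePort(env)}/mcp`;

console.log(mcpUrl({})); // http://localhost:3000/mcp
console.log(mcpUrl({ PORT: '3001' })); // http://localhost:3001/mcp
```

The check matters when `PORT` is set but empty: `Number('')` is 0, and Node.js treats port 0 as a request for any free port, so the printed address wouldn't match the real one.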

**2. List the server's tools**

In your second terminal, ask the server what tools it has. This is the same `tools/list` request Claude sends when it connects. The `Accept` header must list both `application/json` and `text/event-stream`, or the server answers `406 Not Acceptable`:

```bash theme={null}
curl -sS -X POST http://localhost:3000/mcp \
  -H 'Content-Type: application/json' \
  -H 'Accept: application/json, text/event-stream' \
  -d '{"jsonrpc":"2.0","id":2,"method":"tools/list","params":{}}'
```

The reply is one server-sent event whose `data` line lists `roll_dice` with the title, description, and input schema you wrote. The `inputSchema` object is shortened to `...` here:

```text theme={null}
event: message
data: {"result":{"tools":[{"name":"roll_dice","title":"Roll dice","description":"Roll `count` dice with `sides` sides each. Returns each roll and the total.","inputSchema":{...},"execution":{"taskSupport":"forbidden"}}]},"jsonrpc":"2.0","id":2}
```
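
Because the reply is a server-sent event, you can't pass the body straight to `JSON.parse`. This minimal sketch pulls the JSON-RPC messages out of a complete response body, assuming every event's data is JSON. The `parseSseMessages` helper is hypothetical, and the sample is the reply above trimmed to the tool's name and title:

```javascript
// Hypothetical helper: turns a complete text/event-stream body into JSON-RPC messages.
function parseSseMessages(body) {
  return body
    .split(/\r?\n\r?\n/) // a blank line ends each event
    .map((event) =>
      event
        .split(/\r?\n/)
        .filter((line) => line.startsWith('data:'))
        .map((line) => line.slice('data:'.length).replace(/^ /, '')) // drop one optional space
        .join('\n'), // an event can spread its data over several lines
    )
    .filter((data) => data !== '') // skip events that carry no data
    .map((data) => JSON.parse(data)); // assumption: every payload is JSON
}

const sample =
  'event: message\n' +
  'data: {"result":{"tools":[{"name":"roll_dice","title":"Roll dice"}]},"jsonrpc":"2.0","id":2}\n\n';

const [reply] = parseSseMessages(sample);
console.log(reply.result.tools.map((tool) => tool.name)); // [ 'roll_dice' ]
```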

**3. Call the tool**

Call `roll_dice` directly with three 20-sided dice. This is the `tools/call` request Claude sends when it uses the tool:

```bash theme={null}
curl -sS -X POST http://localhost:3000/mcp \
  -H 'Content-Type: application/json' \
  -H 'Accept: application/json, text/event-stream' \
  -d '{"jsonrpc":"2.0","id":3,"method":"tools/call","params":{"name":"roll_dice","arguments":{"sides":20,"count":3}}}'
```

The `data` line carries the text your handler returned, with your own random rolls:

```text theme={null}
event: message
data: {"result":{"content":[{"type":"text","text":"Rolled 3d20: [16, 10, 20] total=46"}]},"jsonrpc":"2.0","id":3}
```
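
You can send the same request from JavaScript with the `fetch` built into Node.js 18 and later. This is a minimal sketch, assuming the server replies with a single event like the one above. The file name `call-tool.mjs` and the helpers `buildToolCall`, `readToolText`, and `callTool` are hypothetical and aren't part of the SDK:

```javascript
// call-tool.mjs (hypothetical file name): the curl tools/call request, sent with fetch.

// Hypothetical helper: the same headers and JSON-RPC body as the curl command.
function buildToolCall(id, name, args) {
  return {
    method: 'POST',
    headers: { 'Content-Type': 'application/json', Accept: 'application/json, text/event-stream' },
    body: JSON.stringify({ jsonrpc: '2.0', id, method: 'tools/call', params: { name, arguments: args } }),
  };
}

// Hypothetical helper. Assumption: the reply is one event with one data line.
function readToolText(body) {
  const line = body.split('\n').find((l) => l.startsWith('data:'));
  if (!line) throw new Error('no data line in the reply');
  const message = JSON.parse(line.slice('data:'.length));
  if (message.error) throw new Error(message.error.message); // JSON-RPC error reply
  return message.result.content.filter((b) => b.type === 'text').map((b) => b.text).join('\n');
}

// Hypothetical helper: sends the call and returns the tool's text.
async function callTool(url, name, args) {
  const res = await fetch(url, buildToolCall(3, name, args));
  if (!res.ok) throw new Error(`HTTP ${res.status}`);
  return readToolText(await res.text());
}

// Contacts the server only when you pass its URL as an argument.
const serverUrl = process.argv[2];
if (serverUrl) {
  callTool(serverUrl, 'roll_dice', { sides: 20, count: 3 }).then(console.log, (err) => {
    console.error(err.message);
    process.exitCode = 1;
  });
}
```

With the server running, try `node call-tool.mjs http://127.0.0.1:3000/mcp`. The numeric address matches the one the server binds to.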

## Connect the server to Claude Code

With the server answering on its own, register it with Claude Code and have Claude call the tool from a prompt. Run these commands in your second terminal from the `mcp-quickstart` folder. By default, `claude mcp add` saves the server for the current project folder, so Claude Code only sees it when you run from that same folder.

**1. Add the server to Claude Code**

Register the server under the name `quickstart`, with the HTTP transport and the local URL:

```bash theme={null}
claude mcp add --transport http quickstart http://localhost:3000/mcp
```

Claude Code confirms where it saved the entry:

```text theme={null}
Added HTTP MCP server quickstart with URL: http://localhost:3000/mcp to local config
```

**2. Check the connection**

List your servers. Claude Code connects to each one to check its health:

```bash theme={null}
claude mcp list
```

A working server shows as connected:

```text theme={null}
Checking MCP server health…

quickstart: http://localhost:3000/mcp (HTTP) - ✔ Connected
```

If it shows an error instead, check that `node server.mjs` is still running in the first terminal.
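
One way to tell a stopped server from a wrong URL is to send a plain GET, because `server.mjs` answers GET on `/mcp` with `405`. This sketch relies on that behavior of this particular server, so it isn't a general MCP health check. The file name `probe.mjs`, both helpers, their messages, and the `fetchImpl` parameter are hypothetical:

```javascript
// probe.mjs (hypothetical file name): a quick check for this quickstart's server only.

// Hypothetical helper. Assumption: only the quickstart's GET /mcp route answers 405 here.
function describeStatus(status) {
  if (status === 405) return 'server is up';
  return `unexpected HTTP ${status}: check the port and the /mcp path`;
}

// Hypothetical helper. fetchImpl can be swapped out to test without a network.
async function probe(url, fetchImpl = fetch) {
  try {
    const res = await fetchImpl(url); // a plain GET
    return describeStatus(res.status);
  } catch {
    return 'nothing answered: start node server.mjs'; // fetch rejects on network errors
  }
}

// Contacts the server only when you pass its URL as an argument.
const target = process.argv[2];
if (target) probe(target).then(console.log);
```

Run it with `node probe.mjs http://127.0.0.1:3000/mcp`. If the server is up but `claude mcp list` still reports an error, compare the URL you registered with the one the server printed.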

**3. Ask Claude to roll dice**

Send Claude one prompt with [`claude -p`](https://code.claude.com/docs/en/headless), which runs it without opening an interactive session and prints the answer. Claude Code names MCP tools `mcp__<server>__<tool>`, so your tool is `mcp__quickstart__roll_dice`. The `--allowedTools` flag lets Claude call it without stopping to ask you:

```bash theme={null}
claude -p "Roll three 20-sided dice using the quickstart server and tell me each roll and the total." \
  --allowedTools "mcp__quickstart__roll_dice"
```

Claude calls your server and reports the rolls it got back. Your numbers and Claude's wording will differ:

```text theme={null}
Rolled 3d20 via the quickstart server:

- Roll 1: **12**
- Roll 2: **4**
- Roll 3: **5**

**Total: 21**
```
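
The `<server>` part of the tool name is the name you gave `claude mcp add` (`quickstart`), not the `quickstart-server` name inside `server.mjs`. This sketch builds and splits names in that pattern, assuming the server name contains no double underscore. The `toolName` and `parseToolName` helpers are hypothetical:

```javascript
// Hypothetical helper: builds a name in the mcp__<server>__<tool> pattern.
const toolName = (server, tool) => `mcp__${server}__${tool}`;

// Hypothetical helper: splits a name back into its parts, or returns null for other tools.
// Assumption: the server name has no "__", so the first "__" after the prefix is the separator.
function parseToolName(name) {
  const match = /^mcp__(.+?)__(.+)$/.exec(name);
  return match ? { server: match[1], tool: match[2] } : null;
}

console.log(toolName('quickstart', 'roll_dice')); // mcp__quickstart__roll_dice
console.log(parseToolName('mcp__quickstart__roll_dice')); // { server: 'quickstart', tool: 'roll_dice' }
```

If you register the server under a different name, change the value you pass to `--allowedTools` to match.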

**4. Confirm the tool ran**

To see the tool call itself rather than Claude's summary of it, run the same prompt with streaming JSON output. `--output-format stream-json` needs `--verbose` alongside it:

```bash theme={null}
claude -p "Roll three 20-sided dice using the quickstart server and tell me each roll and the total." \
  --allowedTools "mcp__quickstart__roll_dice" \
  --output-format stream-json --verbose
```

The output is one JSON object per line, and other tool calls can appear before yours. Look for the `tool_use` block whose `name` is `mcp__quickstart__roll_dice`, which carries the arguments Claude chose. The `tool_result` block after it carries your server's text. Both blocks are shown here with the surrounding fields removed:

```text theme={null}
{"type":"tool_use","name":"mcp__quickstart__roll_dice","input":{"count":3,"sides":20}, ...}
{"type":"tool_result","content":[{"type":"text","text":"Rolled 3d20: [9, 14, 5] total=28"}], ...}
```
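
To find those blocks without scanning the stream by eye, this sketch searches every line for them at any depth, so it doesn't depend on the surrounding fields. It assumes each `tool_use` block has an `id` that the matching `tool_result` repeats as `tool_use_id`, as in the Anthropic Messages API. The file name `find-calls.mjs`, the helpers, and the `--stdin` flag are hypothetical:

```javascript
// find-calls.mjs (hypothetical file name): pairs tool calls with results in stream-json output.

// Hypothetical helper: yields every non-array object nested anywhere inside a parsed value.
function* walk(node) {
  if (node === null || typeof node !== 'object') return;
  if (!Array.isArray(node)) yield node;
  for (const child of Object.values(node)) yield* walk(child);
}

// Hypothetical helper: returns the input and result of each call to the named tool.
function findToolCalls(output, name) {
  const blocks = output
    .split('\n')
    .filter((line) => line.trim() !== '')
    .flatMap((line) => [...walk(JSON.parse(line))]); // one JSON object per line
  return blocks
    .filter((b) => b.type === 'tool_use' && b.name === name)
    .map((use) => ({
      input: use.input,
      // Assumption: a result points back to its call through tool_use_id.
      result: blocks.find((b) => b.type === 'tool_result' && b.tool_use_id === use.id)?.content,
    }));
}

// Hypothetical flag: read the stream from standard input only when asked.
if (process.argv.includes('--stdin')) {
  let text = '';
  process.stdin.setEncoding('utf8');
  process.stdin.on('data', (chunk) => { text += chunk; });
  process.stdin.on('end', () => {
    console.log(JSON.stringify(findToolCalls(text, 'mcp__quickstart__roll_dice'), null, 2));
  });
}
```

Append `| node find-calls.mjs --stdin` to the streaming command. An empty array means no call to the tool appeared in the output.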

In an interactive `claude` session you can ask the same thing in your own words. Without `--allowedTools`, Claude Code asks for your permission before it calls `roll_dice`.

## Put the server in front of claude.ai users

Claude Code reached your server because both run on your machine. When someone adds a connector by URL on claude.ai, in the Claude desktop and mobile apps, or in Cowork, Claude connects to it from Anthropic's infrastructure over the internet, so it can't reach a `localhost` address. To use this server on those surfaces, host it at a public HTTPS URL that people add as a connector. As written, `server.mjs` binds to `127.0.0.1` and uses the SDK app's localhost protection, so review both settings when you host it.
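
As a rough first check before you share a URL, this sketch flags the two problems described above: a loopback address and a scheme other than HTTPS. It doesn't cover private network ranges or test whether the host is really reachable. The `connectorUrlProblem` helper and its messages are hypothetical, and `mcp.example.com` is a placeholder:

```javascript
// Hypothetical helper: returns why a URL can't work as a connector URL, or null if neither check fails.
function connectorUrlProblem(input) {
  const { protocol, hostname } = new URL(input);
  // URL keeps the brackets around IPv6 hostnames, so ::1 appears as "[::1]".
  const isLoopback =
    hostname === 'localhost' || hostname === '[::1]' || /^127(\.\d{1,3}){3}$/.test(hostname);
  if (isLoopback) return 'loopback address';
  if (protocol !== 'https:') return 'not HTTPS';
  return null; // assumption: passing these checks is necessary, not sufficient
}

console.log(connectorUrlProblem('http://localhost:3000/mcp')); // loopback address
console.log(connectorUrlProblem('http://mcp.example.com/mcp')); // not HTTPS
console.log(connectorUrlProblem('https://mcp.example.com/mcp')); // null
```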

Once the server has a public URL, these pages cover each step:

* [Add a connector by URL](/docs/connectors/custom/add-unlisted#add-a-connector-by-url): add the server to your own Claude account as a custom connector
* [Test in Claude as a custom connector](/docs/connectors/building/testing#test-in-claude-as-a-custom-connector): check the connection, the tool list, and a real call from a chat, including how to expose a server that's still on your machine through a tunnel
* [Authentication for connectors](/docs/connectors/building/authentication): add sign-in before real users connect, because this quickstart server lets anyone who can reach it call its tools
* [Publish to the directory](/docs/directory/publish): submit the server for review so people can find it in Claude

## Clean up

When you're done, stop the server by pressing `Ctrl+C` in the first terminal. Then, from the `mcp-quickstart` folder, remove the entry from Claude Code:

```bash theme={null}
claude mcp remove quickstart
```

Claude Code confirms with `Removed MCP server "quickstart" from local config`.

## Next steps

* [Add an interactive UI to your MCP server](/docs/connectors/building/mcp-apps/quickstart): give `roll_dice` a small UI that shows the dice inside the conversation
* [Build an MCP server for Claude](/docs/connectors/building/index): plan a real server around what Claude's client supports, including authentication, result size limits, and timeouts
* [Test your connector](/docs/connectors/building/testing): add your hosted server to Claude as a custom connector and debug connection failures
* [Build your first plugin](/docs/plugins/quickstart): bundle your connector with a skill that teaches Claude when to use it, and submit both to the directory