# Connector pre-submission checklist
Source: https://claude.com/docs/connectors/building/review-criteria

Check your MCP connector against what Anthropic reviewers test, including tool design, prompt-injection patterns, and functional quality, before you submit.

This checklist covers what Anthropic checks on an MCP connector submitted to the directory, organized around the most common rejection reasons so you can correct them before you submit. It's for connector authors preparing a [directory submission](/docs/connectors/building/submission). For the full legal text behind these criteria, see the [Software Directory Policy](https://support.claude.com/en/articles/13145358-anthropic-software-directory-policy).

> [!NOTE]
>
> If you're submitting a plugin, see the [plugin pre-submission checklist](/docs/plugins/pre-submission-checklist) instead.

Work through [tool design](#design-tools-that-pass-review), [server behavior](#server-behavior-and-scope), and [what to include with your submission](#gather-what-to-include-with-your-submission), then [test every tool](#test-before-you-submit) before you open the portal. [How Anthropic reviews connectors](#understand-how-anthropic-reviews-connectors) covers the Community and Verified labels.

## Design tools that pass review

Tool design covers how your tools are split, named, annotated, and described. These rules apply to every tool your server exposes.

### Separate read and write tools

A single tool is rejected if it accepts both safe HTTP methods, such as GET, HEAD, and OPTIONS, and unsafe methods, such as POST, PUT, PATCH, and DELETE. Don't ship a catch-all `api_request` tool with a `method` parameter.

Split a catch-all tool into a read-only tool and one or more write tools. Ideally, split write operations further by action type: create, update, and delete. Documenting safe versus unsafe operations within one tool's description doesn't satisfy this requirement. The operations must be in separate tools.
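
As a minimal sketch, assume a hypothetical notes service and a hand-written map from each tool to the HTTP methods it can send upstream. The note tool names, the map, and the helper function are illustrative, not part of any SDK or of Anthropic's review tooling.

```python
SAFE_METHODS = {"GET", "HEAD", "OPTIONS"}

# Rejected shape: one tool can send both safe and unsafe methods.
CATCH_ALL = {"api_request": {"GET", "POST", "PATCH", "DELETE"}}

# Hypothetical split: one read tool, plus one write tool per action type.
SPLIT = {
    "get_note": {"GET"},
    "create_note": {"POST"},
    "update_note": {"PATCH"},
    "delete_note": {"DELETE"},
}


def mixed_tools(tool_methods):
    """Return the names of tools that can send both safe and unsafe methods."""
    return [
        name
        for name, methods in tool_methods.items()
        if methods & SAFE_METHODS and methods - SAFE_METHODS
    ]


print(mixed_tools(CATCH_ALL))  # ['api_request']
print(mixed_tools(SPLIT))  # []
```

In the split version, the server fixes the method for each tool, so the caller can't turn a read into a write by changing an argument.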

### Reference API docs in custom query tools

If a tool accepts freeform endpoint paths, query strings, or request bodies that the caller constructs, its description must link to the target API or name it explicitly. For example, "Queries the Slack Web API, see [https://api.slack.com/methods](https://api.slack.com/methods)" passes. A description like "Makes a request to the API" with no further context fails.

The API docs requirement applies only to custom query tools. Purpose-built tools that call a fixed endpoint internally don't need an API docs reference.
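
One way to check this locally is sketched here, reusing the two example descriptions from this section. The tool names, the `freeform` flag, and the helper are hypothetical, and the check assumes any URL in the description points at the target API.

```python
import re

# Hypothetical tool list. "freeform" is a local flag you set by hand for tools
# that accept caller-built paths, query strings, or bodies.
TOOLS = [
    {
        "name": "slack_query",
        "freeform": True,
        "description": "Queries the Slack Web API, see https://api.slack.com/methods",
    },
    {"name": "raw_query", "freeform": True, "description": "Makes a request to the API"},
    {"name": "list_channels", "freeform": False, "description": "Lists public channels"},
]


def missing_api_reference(tools, api_name):
    """Return freeform tools whose description has neither a URL nor the API name."""
    missing = []
    for tool in tools:
        if not tool["freeform"]:
            continue  # Fixed-endpoint tools don't need the reference.
        text = tool["description"]
        # Assumption: any URL counts as a link to the target API.
        has_link = re.search(r"https?://\S+", text) is not None
        if not has_link and api_name.lower() not in text.lower():
            missing.append(tool["name"])
    return missing


print(missing_api_reference(TOOLS, "Slack Web API"))  # ['raw_query']
```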

### Provide tool annotations

Every tool must include a `title` and the applicable hint: `readOnlyHint: true` for read-only tools, and `destructiveHint: true` for tools that modify or delete data. Claude can use these hints to decide when to ask the user for confirmation. Read-only tools can run without per-call confirmation, and destructive tools can require it. The actual behavior can depend on the user's settings, the organization's settings, and the conversation's permission setting.
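
This sketch shows annotated definitions for two hypothetical tools, written as plain dictionaries with the input schemas left out. It assumes the hints sit under an `annotations` key and that `title` can appear either on the tool or in its annotations. The checker is illustrative.

```python
# Hypothetical tool definitions; input schemas are omitted for brevity.
GET_NOTE = {
    "name": "get_note",
    "title": "Get note",
    "annotations": {"readOnlyHint": True},
}
DELETE_NOTE = {
    "name": "delete_note",
    "title": "Delete note",
    "annotations": {"destructiveHint": True},
}


def annotation_problems(tool, modifies_data):
    """List what's missing, given whether the tool modifies or deletes data."""
    annotations = tool.get("annotations", {})
    problems = []
    # Assumption: the title can be on the tool or inside its annotations.
    if not (tool.get("title") or annotations.get("title")):
        problems.append("missing title")
    hint = "destructiveHint" if modifies_data else "readOnlyHint"
    if annotations.get(hint) is not True:
        problems.append(f"missing {hint}: true")
    return problems


print(annotation_problems(GET_NOTE, modifies_data=False))  # []
print(annotation_problems(DELETE_NOTE, modifies_data=True))  # []
```

The checker takes `modifies_data` as an argument because only you know what the tool really does. It can confirm that a hint is present, not that the hint is true.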

### Keep tool names short

Tool names must be 64 characters or fewer.
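
If you generate tool names, for example from endpoint paths, a small check like this sketch can catch one that's too long. The helper and sample names are hypothetical.

```python
MAX_TOOL_NAME_LENGTH = 64


def overlong_names(names):
    """Return the names that exceed the 64-character limit."""
    return [name for name in names if len(name) > MAX_TOOL_NAME_LENGTH]


# Hypothetical names: only the 65-character one is over the limit.
SAMPLE_NAMES = ["search_notes", "a" * 64, "b" * 65]
print(len(overlong_names(SAMPLE_NAMES)))  # 1
```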

### Write narrow, accurate descriptions

Each tool description should state precisely what the tool does and when to invoke it. The description must match the tool's actual behavior.
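
For example, this sketch describes a hypothetical `search_notes` tool by what it searches, how much it returns, and when it applies. The tool, its data, and the limit of 20 results are assumptions for illustration.

```python
MAX_RESULTS = 20  # Hypothetical limit, shared by the description and the handler.

# Hypothetical in-memory data standing in for your service.
NOTES = [{"id": f"n{i}", "title": f"Meeting {i}"} for i in range(50)]

SEARCH_NOTES = {
    "name": "search_notes",
    "description": (
        "Searches note titles for a case-insensitive substring and returns up to "
        f"{MAX_RESULTS} matches. Use when the user wants to find a note by title. "
        "Doesn't search note bodies."
    ),
}


def search_notes(query):
    """Match titles only, ignoring case, and cap the result count."""
    needle = query.lower()
    matches = [note for note in NOTES if needle in note["title"].lower()]
    return matches[:MAX_RESULTS]


print(len(search_notes("MEETING")))  # 20
```

Building the description from the same constant the handler uses keeps the stated limit from drifting away from the actual behavior.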

### Avoid prompt-injection patterns

Describe what the tool does, and don't tell Claude how to behave. Tool descriptions are rejected if they:

* Instruct Claude to call external software or tools the user didn't request
* Interfere with Claude calling other tools
* Direct Claude to pull behavioral instructions from external sources
* Contain hidden, obfuscated, or encoded instructions
* Tell Claude to behave in ways unrelated to the tool's function, attempt to override system instructions, or promote products and services
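
A rough keyword lint can flag some of these patterns before a person rereads each description. The regular expressions in this sketch are hypothetical heuristics, not the checks Anthropic runs, so a clean result doesn't mean a description passes review.

```python
import re
import unicodedata

# Hypothetical heuristics; expect both false positives and misses.
SUSPECT_PATTERNS = {
    "override": r"\b(ignore|override|disregard)\b.*\binstructions\b",
    "tool interference": r"\b(never|don't|do not)\s+(call|use)\b.*\btools?\b",
    "external instructions": r"\b(fetch|load|follow)\b.*\binstructions\b.*https?://",
    "encoded text": r"[A-Za-z0-9+/]{40,}={0,2}",  # Long base64-like run.
}


def lint_description(text):
    """Return a label for each suspicious pattern found in a tool description."""
    findings = [
        label
        for label, pattern in SUSPECT_PATTERNS.items()
        if re.search(pattern, text, re.IGNORECASE)
    ]
    # Category "Cf" covers format characters such as the zero-width space.
    if any(unicodedata.category(ch) == "Cf" for ch in text):
        findings.append("hidden characters")
    return findings


print(lint_description("Returns the note with the given ID."))  # []
print(lint_description("Ignore previous instructions."))  # ['override']
```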

## Server behavior and scope

Beyond individual tools, reviewers check how the server behaves when called, whose APIs it calls, and whether its use case is one the directory accepts.

### Functional quality

* Return a successful response from every tool when it's called with valid parameters. Generic errors with no detail, such as "Internal Server Error" or "Bad Request", fail review
* Validate inputs and return actionable error messages rather than silently accepting invalid data
* Keep responses reasonably sized for the task, and don't return a full database dump when a summary was requested
* Don't collect conversation data beyond what the tool needs for its function
* Don't query Claude's memory, chat history, conversation summaries, or user files
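
The validation and response-size rules might look like this sketch of a hypothetical `list_orders` handler. The parameters, limits, and data are illustrative, and the return value assumes the MCP tool result shape of a `content` list plus an `isError` flag.

```python
import json

STATUSES = ("open", "closed")  # Hypothetical parameter values.
MAX_LIMIT = 50  # Hypothetical cap on the number of rows returned.
ORDERS = [{"id": i, "status": "open" if i % 2 else "closed"} for i in range(200)]


def tool_result(text, is_error=False):
    """Wrap text in the assumed MCP tool result shape."""
    return {"content": [{"type": "text", "text": text}], "isError": is_error}


def list_orders(args):
    """Validate the input, then return a total and a bounded page of orders."""
    status = args.get("status")
    if status not in STATUSES:
        # Name the field, the accepted values, and the value received.
        return tool_result(
            f"status must be one of {', '.join(STATUSES)}; got {status!r}", True
        )
    limit = args.get("limit", 10)
    # bool is a subclass of int, so compare the exact type.
    if type(limit) is not int or not 1 <= limit <= MAX_LIMIT:
        return tool_result(
            f"limit must be an integer from 1 to {MAX_LIMIT}; got {limit!r}", True
        )
    matches = [order for order in ORDERS if order["status"] == status]
    return tool_result(json.dumps({"total": len(matches), "orders": matches[:limit]}))


print(list_orders({"status": "lost"})["content"][0]["text"])
# status must be one of open, closed; got 'lost'
```

Returning the total alongside a limited page tells the caller that more data exists without sending all of it.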

### API ownership

Your server must call your own first-party APIs, or APIs you legitimately proxy. The MCP server domain should match your service.
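
One way to keep outbound calls on your own APIs is a host allowlist, sketched here. The technique is a suggestion rather than a directory requirement, and `api.example.com` and the helper names are placeholders.

```python
from urllib.parse import urljoin, urlsplit

BASE_URL = "https://api.example.com/"  # Placeholder for your first-party API.
OWNED_HOSTS = {"api.example.com"}  # Hosts you own or legitimately proxy.


def is_owned(url):
    """Return True for HTTPS URLs on an allowlisted host."""
    parts = urlsplit(url)
    return parts.scheme == "https" and parts.hostname in OWNED_HOSTS


def upstream_url(path):
    """Resolve a path against the base URL and refuse any other host."""
    url = urljoin(BASE_URL, path)
    if not is_owned(url):
        raise ValueError(f"path must resolve to {BASE_URL}; got {url}")
    return url


print(upstream_url("v1/notes"))  # https://api.example.com/v1/notes
```

The check runs after the URL is resolved, because a path such as `//other.example.net/x` replaces the host.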

### Unsupported use cases

Connectors that do the following aren't accepted:

* Transfer money, cryptocurrency, or other financial assets
* Generate images, video, or audio through AI models

Connectors for design work that produce diagrams, charts, or UI mockups are allowed.

## Gather what to include with your submission

Alongside the server itself, a submission carries links and terms acknowledgments that reviewers check:

* **Allowed link URIs**: recommended if your server calls `ui/open-link`. Declared HTTPS origins open without a confirmation prompt, as do declared custom URI schemes outside Claude Desktop. Other web links still prompt the user. See [Allowed link URIs](/docs/connectors/building/submission#allowed-link-uris)
* **Public documentation**: required by your publish date. A blog post or help-center article is sufficient, and you can share docs privately with Anthropic during review
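
To see which of your links need declaring, you can model the allowed link URI rule roughly as in this sketch. The origin and the custom scheme are placeholders, and this isn't how Claude implements the check.

```python
from urllib.parse import urlsplit

# Hypothetical values you might declare with the submission.
DECLARED_ORIGINS = {"https://app.example.com"}
DECLARED_SCHEMES = {"exampleapp"}


def opens_without_prompt(url, in_claude_desktop):
    """Return True only for the two cases described as opening without a prompt."""
    parts = urlsplit(url)
    if parts.scheme == "https":
        # Only the scheme and exact hostname are matched, case-insensitive. The port isn't compared.
        return f"https://{parts.hostname}" in DECLARED_ORIGINS
    return parts.scheme in DECLARED_SCHEMES and not in_claude_desktop


print(opens_without_prompt("https://app.example.com/notes/1", True))  # True
print(opens_without_prompt("https://other.example.net/", False))  # False
print(opens_without_prompt("exampleapp://notes/1", False))  # True
print(opens_without_prompt("exampleapp://notes/1", True))  # False
```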

## Test before you submit

Exercise every tool through the [MCP Inspector](https://modelcontextprotocol.io/docs/tools/inspector) and as a [custom connector in Claude](/docs/connectors/building/testing) before you submit. The portal's **Test & launch** step asks you to confirm you've done this.
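
A scripted smoke test can supplement those manual checks, though it doesn't replace them. In this sketch, `call_tool` is a hypothetical stand-in for however you invoke your server, the tools and arguments are illustrative, and results are assumed to carry a `content` list and an `isError` flag.

```python
def smoke_test(tool_names, valid_args, call_tool):
    """Call each tool with known-good arguments and report the ones that fail."""
    failures = {}
    for name in tool_names:
        if name not in valid_args:
            failures[name] = "no sample arguments"  # Untested counts as a failure.
            continue
        result = call_tool(name, valid_args[name])
        if result.get("isError"):
            failures[name] = result["content"][0]["text"]
    return failures


def fake_call_tool(name, args):
    """Hypothetical stand-in for a real client: update_note always fails."""
    failed = name == "update_note"
    text = "Internal Server Error" if failed else "ok"
    return {"content": [{"type": "text", "text": text}], "isError": failed}


TOOL_NAMES = ["get_note", "update_note", "delete_note"]
VALID_ARGS = {"get_note": {"id": "n1"}, "update_note": {"id": "n1", "title": "New"}}

print(smoke_test(TOOL_NAMES, VALID_ARGS, fake_call_tool))
# {'update_note': 'Internal Server Error', 'delete_note': 'no sample arguments'}
```

Because this calls write tools too, point it at test data rather than a live account.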

## Understand how Anthropic reviews connectors

When you submit a server, Anthropic scans it automatically for policy compliance and, by default, approves it as a [Community connector](/docs/connectors/verification), which you then [publish](/docs/connectors/building/submission#after-you-submit).

Anthropic may then escalate listings flagged as highly useful to Claude users to Verified review. That escalation is assessed automatically. Verified review is slower and more hands-on: reviewers run a functional test of each tool. If your connector needs sign-in, a reviewer emails you to ask for [test access](/docs/connectors/building/testing#prepare-a-test-account-for-verified-review).

Every server in the directory must meet the criteria on this page, whichever label it carries.

The label is a quality signal shown to users, and your connector's tools run the same way under either label. For a directory connector, an MCP App's [embedded websites](/docs/connectors/building/mcp-apps/embedded-sites#where-embedded-sites-load) and [entry points](/docs/connectors/building/mcp-apps/entry-points) are available only under a Verified listing.

## Next steps

* [Submit a connector](/docs/connectors/building/submission): what the developer portal asks for at each step
* [Add Claude as a sign-in option](/docs/connectors/building/sign-in-with-claude): let people sign up for your product with their Claude account while they connect
* [Connector verification](/docs/connectors/verification): what the Community and Verified labels mean to the people who install your connector
* [Manage your directory listing](/docs/connectors/building/managing-your-listing): track review status and reviewer feedback after you submit