# Add Claude as a sign-in option for your connector
Source: https://claude.com/docs/connectors/building/sign-in-with-claude

Let new users sign up for your application with their Claude account while they add your MCP connector in Claude.

Add Claude as a sign-in option so that Claude users can become your users. When they add your connector, they can use their Claude account to create an account with you or link an existing one, and then use the same Claude account to sign back in later.

This page is for developers whose remote connector has a [Verified listing](/docs/connectors/verification#list-your-own-connector) in the directory. The sign-in option is in beta. You set it up with an [OAuth app in the Claude Console](https://platform.claude.com/docs/en/manage-claude/oauth-apps/sign-in-with-claude).

> [!NOTE]
>
> These cases are covered on other pages:
>
> * **Listing your connector first**: see [Submit a connector](/docs/connectors/building/submission)
> * **Adding the sign-in option only to your app or website**: see [Let people sign in with Claude](https://platform.claude.com/docs/en/manage-claude/oauth-apps/sign-in-with-claude)
> * **Connecting an organization's users automatically**: see [Enterprise Managed Auth](/docs/connectors/building/enterprise-managed-auth)

To start building, go to [Requirements for signing in with Claude](#requirements-for-signing-in-with-claude).

## Why add Claude as a sign-in option

Signing up and connecting happen in one flow that ends back in Claude, which helps you do the following:

* **Acquire new users**: Claude users become your users by signing up from inside Claude
* **Reduce drop-off at sign-up**: new users sign up with their Claude account instead of creating a separate login
* **Reach Claude users where they already work**: people find and add connectors from inside Claude, such as from the directory or a suggestion in a chat
* **Offer one login everywhere**: the same option works in your app or website

## What people see during sign-in

On the [plans and apps that offer the option](#where-claude-offers-the-sign-in-option), a person who adds your connector first sees a dialog box that asks **How do you want to sign in?**

![Dialog box in Claude titled Connect Example that asks How do you want to sign in? The first option is Continue with Claude, with the line Sign up or sign back in as user@example.com. The second option is Use a different login, with the line Another email, Google, or work sign-in.](https://mintcdn.com/claude-ai/-Fz32rmn65gVTKk1/images/connectors/sign-in-with-claude-dialog.png?fit=max\&auto=format\&n=-Fz32rmn65gVTKk1\&q=85\&s=14c09134c7373a4e401cfbad32b21b97)

**Use a different login** opens your usual login page. A new user who selects **Continue with Claude** goes through these pages:

1. Claude's approval page, which shows your OAuth app's name and the details that the app asks for
2. Your sign-up steps, including your [privacy policy and terms](#requirements-for-signing-in-with-claude)
3. Your permission screen, where the person allows Claude to access their account with you

The person then returns to Claude, where your connector is now connected. If you want people to see your site first, you can [show your own page](#add-the-claude-buttons) before Claude's approval page.

### Where Claude offers the sign-in option

Claude shows the **How do you want to sign in?** dialog box on claude.ai, including in a phone's browser, and in Claude Desktop. It appears when a person adds your connector from places such as these:

* Your listing in the [Connectors Directory](/docs/connectors/directory)
* A [connector suggestion](/docs/connectors/building/directory-vs-custom#suggested-connectors) in a chat, in Cowork, or on the **Code** tab
* A plugin that includes your listing's server address

Whether the dialog box appears depends on the person's plan and app:

* **Free, Pro, Max, and Ultra plans**: the dialog box appears when the person adds your connector, and again when they retry an unfinished first sign-in
* **Team plan**: the dialog box appears when a member first connects your connector, and again when they retry an unfinished first sign-in. It doesn't appear when an Owner adds the connector for the organization
* **Enterprise plan**: the dialog box appears only on your connector's [test page](https://platform.claude.com/docs/en/manage-claude/oauth-apps/sign-in-from-your-connector-test#test-your-connector). To reach Enterprise organizations, support [auto-connect](/docs/connectors/building/enterprise-managed-auth) too
* **Claude mobile apps**: the dialog box doesn't appear, on any plan

Without the dialog box, people connect through your login page as usual. See [more cases with no dialog box](https://platform.claude.com/docs/en/manage-claude/oauth-apps/sign-in-from-your-connector-test#when-claude-doesnt-send-the-parameter).
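The plan and app rules above can be summarized as a lookup, which might help when you plan test cases. This is a minimal sketch: the function and the plan, app, and event names are hypothetical labels. It leaves out the additional cases in the linked page.

```python
# Hypothetical labels for the events described in the list of plans and apps.
INDIVIDUAL_EVENTS = {"add_connector", "retry_first_sign_in"}

DIALOG_EVENTS = {
    "free": INDIVIDUAL_EVENTS,
    "pro": INDIVIDUAL_EVENTS,
    "max": INDIVIDUAL_EVENTS,
    "ultra": INDIVIDUAL_EVENTS,
    # An Owner adding the connector for the organization is not in this set.
    "team": {"member_first_connect", "retry_first_sign_in"},
    "enterprise": {"test_page"},
}


def expects_dialog(plan: str, app: str, event: str) -> bool:
    """Return True if the listed rules say the dialog box should appear."""
    if app == "mobile_app":
        # The Claude mobile apps never show the dialog box, on any plan.
        return False
    return event in DIALOG_EVENTS.get(plan, set())
```

Claude decides when to show the dialog box, so your server doesn't need this logic at runtime. It only needs to check whether a request includes `idp_hint=claude`.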

## How signing in with Claude works

Signing in with Claude uses OpenID Connect (OIDC). Anthropic is the OpenID provider, and your authorization server is the client. The sign-in runs inside the [OAuth flow that connects Claude to your server](/docs/connectors/building/authentication), so there are two requests:

* **Claude's request** goes to your authorization server and asks for access to the person's account. If the person selects **Continue with Claude** in [Claude's dialog box](#what-people-see-during-sign-in), the request has one more parameter, `idp_hint=claude`
* **Your sign-in request** goes to `auth.claude.com` and asks who the person is. It's an authorization code flow with PKCE that ends with a signed ID token

With the ID token, your authorization server finds or creates the person's account. After the person allows access on your permission screen, your server completes Claude's request as usual. For the full flow, see [Let people sign up from your connector](https://platform.claude.com/docs/en/manage-claude/oauth-apps/sign-in-from-your-connector) and [How to sign users in](https://platform.claude.com/docs/en/manage-claude/oauth-apps/sign-in-with-claude-flow) in the Claude Platform docs.

![Sequence diagram with three participants: Claude, your authorization server, and auth.claude.com. 1, Claude sends its authorization request to your authorization server with idp_hint=claude. 2, your authorization server can show a Continue with Claude page, which is optional. 3, it sends its own sign-in request to auth.claude.com. 4, the person approves the request there. 5, your authorization server exchanges the returned code for an ID token. 6, it finds or creates the account and shows your permission screen. 7, it returns your authorization code to Claude. Steps 3 to 5 are the OpenID Connect sign-in, which runs inside the request from Claude. Requests are solid arrows and responses are dashed arrows.](https://mintcdn.com/claude-ai/-Fz32rmn65gVTKk1/images/connectors/sign-in-with-claude-flow.svg?fit=max\&auto=format\&n=-Fz32rmn65gVTKk1\&q=85\&s=00f0c8ba97968d60986a0acbc0bb5e25)
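Steps 1 and 3 of the diagram can be sketched as follows, skipping the optional page in step 2. The sketch assumes standard OIDC and PKCE (`S256`) parameters and the scopes `openid email profile`. The function names, the `/login` path, and the `pending` store are hypothetical. The authorization endpoint is passed in because its exact URL on `auth.claude.com` comes from the Claude Platform docs.

```python
import base64
import hashlib
import secrets
from urllib.parse import parse_qs, urlencode, urlsplit


def pkce_challenge(verifier: str) -> str:
    """Return the S256 code challenge: unpadded base64url of SHA-256."""
    digest = hashlib.sha256(verifier.encode("ascii")).digest()
    return base64.urlsafe_b64encode(digest).rstrip(b"=").decode("ascii")


def next_redirect(request_url: str, authorize_endpoint: str, client_id: str,
                  redirect_uri: str, pending: dict) -> str:
    """Hypothetical helper: choose where to send the browser next.

    Assumption: Claude's request was already validated as usual.
    """
    original_query = urlsplit(request_url).query
    if parse_qs(original_query).get("idp_hint") != ["claude"]:
        # No hint: use the normal login page ("/login" is a placeholder).
        return f"/login?{original_query}"

    state = secrets.token_urlsafe(32)
    nonce = secrets.token_urlsafe(32)
    verifier = secrets.token_urlsafe(64)  # 86 characters; PKCE allows 43 to 128

    # Save Claude's request so the server can complete it after sign-in.
    pending[state] = {
        "claude_request": original_query,
        "nonce": nonce,
        "code_verifier": verifier,
    }

    # Assumption: standard OIDC authorization request parameters.
    query = urlencode({
        "response_type": "code",
        "client_id": client_id,
        "redirect_uri": redirect_uri,
        "scope": "openid email profile",
        "state": state,
        "nonce": nonce,
        "code_challenge": pkce_challenge(verifier),
        "code_challenge_method": "S256",
    })
    return f"{authorize_endpoint}?{query}"
```

The two requests keep separate `state` values: Claude's stays inside the saved request, and yours links the callback to it. In a real server, `pending` would typically be short-lived storage tied to the browser session rather than an in-memory dictionary.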

### What your product receives from Claude

The ID token from `auth.claude.com` holds the details that the person approved:

* **User identifier**: the `sub` claim, which stays the same each time the person signs in through your OAuth app. Use it to find their account
* **Email address**: sent when you request the `email` scope. Use it with the [`email_verified` claim](https://platform.claude.com/docs/en/manage-claude/oauth-apps/sign-in-with-claude-scopes-tokens-and-claims#email-verified) to [match an existing account](https://platform.claude.com/docs/en/manage-claude/oauth-apps/sign-in-with-claude-flow#map-the-user-to-your-own-account-data-model)
* **Name**: sent when you request the `profile` scope, if the account has a name
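Before your server relies on these details, it should confirm that the token was issued for your app and for this sign-in. This sketch shows common OIDC claim checks and assumes that a JWT library has already verified the token's signature. The function name, the 60-second leeway, and the standard claim names `email` and `name` are assumptions, and the expected issuer value is passed in.

```python
import time
from typing import Optional


class InvalidIdToken(Exception):
    """Hypothetical error for an ID token that fails a claim check."""


def read_identity(claims: dict, issuer: str, client_id: str, nonce: str,
                  now: Optional[float] = None, leeway: int = 60) -> dict:
    """Check claims from a signature-verified ID token and return the details."""
    now = time.time() if now is None else now

    if claims.get("iss") != issuer:
        raise InvalidIdToken("unexpected issuer")

    # In OIDC, "aud" can be one string or a list of strings.
    aud = claims.get("aud")
    if client_id not in (aud if isinstance(aud, list) else [aud]):
        raise InvalidIdToken("token was not issued for this app")

    exp = claims.get("exp")
    if not isinstance(exp, (int, float)) or now > exp + leeway:
        raise InvalidIdToken("token is expired")

    # The nonce ties the token to the sign-in request that this server sent.
    if claims.get("nonce") != nonce:
        raise InvalidIdToken("nonce mismatch")

    if not claims.get("sub"):
        raise InvalidIdToken("missing user identifier")

    # Assumption: standard OIDC claim names. Email and name can be absent.
    return {
        "sub": claims["sub"],
        "email": claims.get("email"),
        "email_verified": claims.get("email_verified") is True,
        "name": claims.get("name"),
    }
```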

Your product never receives the credentials that the person uses to sign in to Claude. Approving a sign-in that asks only for these details doesn't let your OAuth app use Claude on the person's behalf or bill them. For the full reference, see [Sign-in scopes, tokens, and claims](https://platform.claude.com/docs/en/manage-claude/oauth-apps/sign-in-with-claude-scopes-tokens-and-claims).
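One possible way to map these details to an account is to look up `sub` first, then check whether an account already has the same email address, and then check `email_verified`. In this sketch, the `Account` model, the action names, and the `same_email` function that compares addresses are hypothetical.

```python
from dataclasses import dataclass
from typing import Callable, List, Optional, Tuple


@dataclass
class Account:
    """Hypothetical account record in your product."""
    account_id: str
    email: str
    claude_sub: Optional[str] = None


def resolve_account(claims: dict,
                    accounts: List[Account],
                    same_email: Callable[[str, str], bool]
                    ) -> Tuple[str, Optional[Account]]:
    """Return a hypothetical next action and the matching account, if any."""
    # 1. Returning user: "sub" is stable for your OAuth app.
    for account in accounts:
        if account.claude_sub == claims["sub"]:
            return "sign_in", account

    # 2. Possible existing account: match the email, then check
    #    "email_verified", which is either true or absent.
    email = claims.get("email")
    if email:
        for account in accounts:
            if same_email(account.email, email):
                if claims.get("email_verified") is True:
                    return "verified_match", account
                return "unverified_match", account

    # 3. New user: create nothing yet. The sign-up steps show your privacy
    #    policy and terms before the account is created.
    return "sign_up", None
```

Checking `sub` first means that a later change of email address doesn't detach the person from their account.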

## Requirements for signing in with Claude

The Claude Platform docs have the full lists of [requirements for your connector](https://platform.claude.com/docs/en/manage-claude/oauth-apps/sign-in-from-your-connector#before-you-begin) and [requirements for your OAuth app](https://platform.claude.com/docs/en/manage-claude/oauth-apps/sign-in-with-claude-setup#prerequisites). To offer the sign-in option, you need each of these:

* **A published, Verified listing**: the connector is remote and has one server address, and its [**Authentication requirement**](/docs/connectors/building/authentication#enter-your-oauth-client-in-the-developer-portal) is **Always required**. It doesn't show a form, such as a region picker, in Claude before it connects. [Anthropic decides which listings are Verified](/docs/connectors/verification#list-your-own-connector)
* **A Claude Platform account**: a [Claude Console](https://platform.claude.com) organization on the Claude API, where you have the Admin role. If you use Claude only through a cloud platform, [create a separate organization](https://platform.claude.com/docs/en/manage-claude/oauth-apps/sign-in-with-claude-setup#prerequisites)
* **An OAuth app**: you create it in that organization. Your server authenticates as the app with a client secret or a signed JWT. Use the same app for both your product and your connector. Each app gives a person a different identifier (`sub`), so two apps can lead to two accounts for the same person
* **One Claude account that manages both the app and the listing**: your connector appears in the app's settings only for an Admin of the Console organization who also manages the listing on claude.ai. On a Team or Enterprise plan, use an account with the Owner or Primary Owner role
* **Control of your authorization server**: you can change its authorization endpoint, login page, and permission screen, even if a vendor hosts them
* **A privacy policy and terms**: under Section 2 of the [Linked Identity Terms](https://www.anthropic.com/legal/linked-identity-terms), you must present both to the person before creating an account for them. The section also says when you must delete Sign-In Data, such as name and email address

To build and publish, you also need items such as a test server and a domain of your own.
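When your server authenticates as the OAuth app with a signed JWT, it sends the JWT when it exchanges the code for an ID token. This sketch builds the request without sending it. The signed JWT uses the standard `client_assertion` fields from RFC 7523, in a JSON body. The function name is hypothetical, and the token endpoint is passed in.

```python
import json
from urllib.request import Request

# Standard assertion type for JWT client authentication (RFC 7523).
JWT_BEARER = "urn:ietf:params:oauth:client-assertion-type:jwt-bearer"


def build_token_request(token_endpoint: str, client_id: str, code: str,
                        redirect_uri: str, code_verifier: str,
                        signed_jwt: str) -> Request:
    """Hypothetical helper: build the code-for-token exchange request."""
    body = {
        "grant_type": "authorization_code",
        "code": code,
        "redirect_uri": redirect_uri,
        "code_verifier": code_verifier,  # the PKCE verifier saved earlier
        "client_id": client_id,
        "client_assertion_type": JWT_BEARER,
        "client_assertion": signed_jwt,
    }

    return Request(
        token_endpoint,
        data=json.dumps(body).encode("utf-8"),
        headers={"Content-Type": "application/json"},
        method="POST",
    )
```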

> [!NOTE]
>
> Signing in with Claude is a Beta Service: prerelease software provided under your agreement with Anthropic, such as the [Commercial Terms of Service](https://www.anthropic.com/legal/commercial-terms), and the [Service Specific Terms](https://www.anthropic.com/legal/service-specific-terms). Endpoints, parameters, and behavior can change during the beta. The service might not be suitable for production use.

## Set up signing in with Claude

These steps are a summary. For the full instructions, see [Set up and publish your sign-in app](https://platform.claude.com/docs/en/manage-claude/oauth-apps/sign-in-with-claude-setup) and [Test and turn on sign-up from your connector](https://platform.claude.com/docs/en/manage-claude/oauth-apps/sign-in-from-your-connector-test) in the Claude Platform docs.

Anthropic reviews both your OAuth app and the sign-in option. These steps submit the option after the app's status is **Active**. If the Claude Console offers it, you can [submit both together](https://platform.claude.com/docs/en/manage-claude/oauth-apps/sign-in-from-your-connector-test#include-connectors).

**1. Create the OAuth app**

In the Claude Console, go to [**OAuth apps**](https://platform.claude.com/customers/oauth-apps) and [create a sign-in app](https://platform.claude.com/docs/en/manage-claude/oauth-apps/sign-in-with-claude-setup), or open the one that your product already uses. Then [set it up for your connector](https://platform.claude.com/docs/en/manage-claude/oauth-apps/sign-in-from-your-connector#set-up-your-oauth-app). A new app starts in testing, where only its test users can sign in.

**2. Write the sign-in code**

On your authorization server, [add a Claude button](#add-the-claude-buttons) and [handle Claude's request](https://platform.claude.com/docs/en/manage-claude/oauth-apps/sign-in-from-your-connector#handle-claudes-request). Then [try the flow on a test server](https://platform.claude.com/docs/en/manage-claude/oauth-apps/sign-in-from-your-connector#test-on-your-test-server).

**3. Test your connector**

Deploy your changes to the authorization server that your listing uses. While the app is in testing, show the login page's button only to your test users. In the Claude Console, open the app from **OAuth apps**. On its **Settings** tab, find your connector under **Connectors** and click **Test sign-in** to [test with the **How do you want to sign in?** dialog box](https://platform.claude.com/docs/en/manage-claude/oauth-apps/sign-in-from-your-connector-test#test-your-connector).

**4. Publish the app for review**

If you haven't yet, [publish the app](https://platform.claude.com/docs/en/manage-claude/oauth-apps/sign-in-with-claude-setup#publish-the-app) so that any Claude user can sign in. Continue when its status is **Active**.

**5. Submit the sign-in option for review**

Show the login page's button to everyone, and switch to your organization's default workspace in the Claude Console. Open the app from **OAuth apps**. On its **Settings** tab, under **Connectors**, click **Submit for review** and select the connectors whose servers use this app. [Check the connector's status](https://platform.claude.com/docs/en/manage-claude/oauth-apps/sign-in-from-your-connector-test#turn-on-the-dialog-box) there. After it reads **Live**, the **How do you want to sign in?** dialog box reaches your users within about 2 hours.
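Steps 3 and 5 change who sees the login page's button, but visitors to that page haven't signed in yet. One possible approach, sketched here, is a release flag plus a signed preview cookie that you give to your test users. The flag, the cookie format, and the function names are all hypothetical.

```python
import hashlib
import hmac
from typing import Optional, Set


def _sign(secret: bytes, tester: str) -> str:
    """Return a hex HMAC-SHA256 signature of the tester's ID."""
    return hmac.new(secret, tester.encode("utf-8"), hashlib.sha256).hexdigest()


def make_preview_cookie(secret: bytes, tester: str) -> str:
    """Hypothetical cookie format: "<tester>.<signature>"."""
    return f"{tester}.{_sign(secret, tester)}"


def show_claude_button(released: bool, cookie: Optional[str],
                       secret: bytes, testers: Set[str]) -> bool:
    """Decide whether the login page shows the Claude button."""
    if released:
        return True  # Step 5: show the button to everyone.
    if not cookie:
        return False
    # Step 3: show the button only to listed test users with a valid cookie.
    tester, _, signature = cookie.rpartition(".")
    expected = _sign(secret, tester)
    return tester in testers and hmac.compare_digest(
        signature.encode("utf-8"), expected.encode("utf-8")
    )
```

The cookie in this sketch has no expiry. Removing someone from `testers` hides the button from them.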

## Add the Claude buttons

Your authorization server can show a Claude button in two places:

* **Your login page (required)**: add a Claude button next to your other options. People who signed up with Claude have no password with you, so they need this button when they come back
* **A page for requests with `idp_hint=claude` (optional)**: Claude [sends this parameter](#how-signing-in-with-claude-works) when a person chooses to sign in with Claude. You can redirect them straight to Claude's approval page. If you want them to see your site first, show a page with one Claude button and your product's name

Either button can use any of these phrases:

* Sign in with Claude
* Sign up with Claude
* Continue with Claude
* Log in with Claude
* Link your Claude account
* Link your Claude identity

![The Continue with Claude and Sign in with Claude buttons, each in a light and a dark version, with the Claude logo before the words.](https://mintcdn.com/claude-ai/-Fz32rmn65gVTKk1/images/connectors/sign-in-with-claude-buttons.svg?fit=max\&auto=format\&n=-Fz32rmn65gVTKk1\&q=85\&s=ab19fa9fe3296ac8533a1ccf3ab4f6d6)

Use the light or the dark button. Copy its HTML and CSS from [Claude buttons](https://platform.claude.com/docs/en/manage-claude/oauth-apps/buttons#sign-in-with-claude), which also has the colors and the logo file.
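The optional page for requests with `idp_hint=claude` needs only your product's name and one button. This minimal sketch renders it and accepts only the phrases listed above. The function name and the start URL are hypothetical, and the plain link is a placeholder for the official button HTML and CSS.

```python
from html import escape

# The phrases that a Claude button can use.
ALLOWED_LABELS = {
    "Sign in with Claude",
    "Sign up with Claude",
    "Continue with Claude",
    "Log in with Claude",
    "Link your Claude account",
    "Link your Claude identity",
}


def render_claude_page(product_name: str, start_url: str,
                       label: str = "Continue with Claude") -> str:
    """Hypothetical helper: return HTML with the product name and one button."""
    if label not in ALLOWED_LABELS:
        raise ValueError(f"unsupported button label: {label!r}")
    # Placeholder markup: replace the link with the official button.
    return (
        f"<h1>{escape(product_name)}</h1>\n"
        f'<a href="{escape(start_url)}">{escape(label)}</a>'
    )
```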

## Next steps

* [Let people sign up from your connector](https://platform.claude.com/docs/en/manage-claude/oauth-apps/sign-in-from-your-connector): build the flow on your authorization server
* [Set up and publish your sign-in app](https://platform.claude.com/docs/en/manage-claude/oauth-apps/sign-in-with-claude-setup): create, test, and publish the OAuth app
* [How to sign users in](https://platform.claude.com/docs/en/manage-claude/oauth-apps/sign-in-with-claude-flow): see code samples for each sign-in step