# Serve skills from your MCP server
Source: https://claude.com/docs/connectors/building/skills

Serve skills from your MCP server to Claude with the Skills extension: capabilities, skill entries, frontmatter rules, limits, scanning, and testing.

Skills over MCP lets your MCP server give Claude [skills](/docs/skills/overview). It uses the MCP [Skills extension](https://modelcontextprotocol.io/extensions/skills/overview).

This page is for MCP server developers. Start with [Declare the Skills extension](#declare-the-skills-extension).

> [!NOTE]
>
> To use a server's skills, see [Use skills from MCP servers](https://code.claude.com/docs/en/mcp#use-skills-from-mcp-servers).

## Where your skills load

Your skills load in these apps:

* **Claude Code**: in the [supported setups](https://code.claude.com/docs/en/mcp#requirements-for-skills-from-mcp-servers). Skills from a connector added on claude.ai require v2.1.347 or later. Skills from other servers require v2.1.331 or later.
* **Chats in Claude**: from [connectors](/docs/connectors/getting-started), on the web and in the desktop and mobile apps, on Pro, Max, Ultra, Team, and Enterprise plans

These chats don't load skills:

* Chats outside the [unified Claude experience](https://support.claude.com/en/articles/16761823-claude-cowork-and-chat-are-one-claude), which combines chat and Cowork. If the message box offers a choice of **Chat** or **Cowork**, the account doesn't have the unified experience.
* Chats without a [supported model](https://code.claude.com/docs/en/mcp#where-mcp-skills-are-supported), and most chats with **Auto** selected in the model picker
* Chats in an organization with a compliance setting such as HIPAA

For members who sign in on a Team or Enterprise plan, the organization must [turn skills on](https://code.claude.com/docs/en/mcp#turn-on-skills-for-an-organization) before Claude can load them. Anthropic keeps skills off for some connectors. Claude can [ask the user](https://code.claude.com/docs/en/mcp#approvals-for-mcp-skills) before it loads a skill.

Chats and [Claude Code setups](https://code.claude.com/docs/en/mcp#where-mcp-skills-are-supported) that can't load skills can still get your tool list. If a tool does the same job as a skill, keep the tool in `tools/list`. Accept calls to that tool even when a request declares the Skills extension.

## Declare the Skills extension

Serve [MCP revision 2026-07-28](https://modelcontextprotocol.io/specification/2026-07-28) over Streamable HTTP, or over stdio for Claude Code. Keep answering `initialize` for the earlier revisions that you already serve. Add these members to your `server/discover` response. The example leaves out the response's other members:

```json
{
  "supportedVersions": ["2026-07-28"],
  "capabilities": {
    "resources": {},
    "extensions": { "io.modelcontextprotocol/skills": {} }
  }
}
```
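
If you build the response yourself, merge these members in without dropping the ones you already send. This is a minimal sketch, assuming your server holds the `server/discover` result as a plain dictionary. The `add_skills_members` helper is hypothetical and isn't part of any SDK.

```python
REVISION = "2026-07-28"
SKILLS_EXTENSION = "io.modelcontextprotocol/skills"


def add_skills_members(result: dict) -> dict:
    """Hypothetical helper: return a copy of result that declares the extension."""
    # Keep any versions the server already lists, and add the revision once.
    versions = list(result.get("supportedVersions", []))
    if REVISION not in versions:
        versions.append(REVISION)

    # Copy capabilities so the caller's dictionary isn't changed.
    capabilities = dict(result.get("capabilities", {}))
    capabilities.setdefault("resources", {})

    # Existing extension settings come last, so they win over the empty default.
    capabilities["extensions"] = {
        SKILLS_EXTENSION: {},
        **capabilities.get("extensions", {}),
    }
    return {**result, "supportedVersions": versions, "capabilities": capabilities}
```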

The TypeScript SDK (`@modelcontextprotocol/server` 2.5.0) can serve skills for you. It declares the extension, computes the digests, and answers `skills/list`, `skills/get`, and `resources/read`. To set it up, follow the [SDK's skills guide](https://ts.sdk.modelcontextprotocol.io/v2/servers/skills).

With the TypeScript SDK, serve with `createMcpHandler` or `serveStdio`. If you call `server.connect()` with a Streamable HTTP or stdio transport instead, your server refuses `server/discover`, and Claude lists no skills.

The Python SDK (`mcp` 2.3.0) has no skills helper, so add the methods with its `Extension` class.

Include `resultType: "complete"`, an integer `ttlMs`, and `cacheScope` (`"public"` or `"private"`) in the result of each of these methods:

* **`skills/list`**: return one entry per skill in `skills`
* **`skills/get`**: return the current entry for `params.uri` in `skill`. For a connector, each load needs this call.
* **`resources/read`**: return one `contents` item with the requested `uri` and `text` or `blob`
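
The shared members and the choice between `text` and `blob` can be sketched as follows. The helper names, the 60-second `ttlMs`, and the `"private"` default are assumptions for illustration. The sketch sends a file as `text` when it decodes as UTF-8, and as a base64 `blob` otherwise.

```python
import base64


def complete(payload: dict, ttl_ms: int = 60_000, cache_scope: str = "private") -> dict:
    """Hypothetical helper: add the shared members. The defaults are assumptions."""
    # An exact type check rejects floats and booleans.
    if type(ttl_ms) is not int:
        raise TypeError("ttlMs must be an integer")
    if cache_scope not in ("public", "private"):
        raise ValueError("cacheScope must be 'public' or 'private'")
    return {
        "resultType": "complete",
        "ttlMs": ttl_ms,
        "cacheScope": cache_scope,
        **payload,
    }


def read_result(uri: str, data: bytes) -> dict:
    """Hypothetical helper: build a resources/read result with one contents item."""
    try:
        item = {"uri": uri, "text": data.decode("utf-8")}
    except UnicodeDecodeError:
        # Bytes that aren't valid UTF-8 go out as base64.
        item = {"uri": uri, "blob": base64.b64encode(data).decode("ascii")}
    return complete({"contents": [item]})
```

Starting from raw bytes avoids the newline conversion that reading a file in text mode can apply, which would change the content you serve.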

Declare the extension and answer these methods even when a request's client capabilities don't name the extension. Claude Code v2.1.332 or later names it on `skills/list` and `skills/get`.

Claude Code also calls `resources/list`, where an empty list is enough.
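
A router that follows these rules never looks at the client's capabilities. This minimal sketch covers the list and lookup methods and leaves out `resources/read`. The `route` function, the cache values, and the use of Python exceptions in place of JSON-RPC errors are assumptions. The 2026-07-28 schema also requires the cache members on `resources/list`.

```python
# Assumed values: pick a ttlMs and cacheScope that fit your server.
COMMON = {"resultType": "complete", "ttlMs": 60_000, "cacheScope": "private"}


def route(method: str, params: dict, entries: dict[str, dict]) -> dict:
    """Hypothetical router. entries maps each SKILL.md uri to its current entry."""
    # No branch here depends on whether the client named the extension.
    if method == "skills/list":
        return {**COMMON, "skills": list(entries.values())}

    if method == "skills/get":
        # Look up params.uri as an exact string.
        entry = entries.get(params["uri"])
        if entry is None:
            raise LookupError(f"unknown skill: {params['uri']}")
        return {**COMMON, "skill": entry}

    if method == "resources/list":
        # An empty list is enough for Claude Code.
        return {**COMMON, "resources": []}

    raise NotImplementedError(method)
```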

## List your skills

Each `skills/list` entry describes one skill:

```json
{
  "uri": "skill://pdf/SKILL.md",
  "frontmatter": { "name": "pdf", "description": "Fill PDF forms" },
  "resources": [
    {
      "uri": "skill://pdf/SKILL.md",
      "digest": "sha256:ee6024f82b2b67a88a67e49b6a8e90d82ce5084f5e5df5cb26c7a3c6d392b3ae",
      "size": 89
    }
  ]
}
```

Follow these rules for each entry:

* **`uri`**: the address of `SKILL.md`. Claude compares exact strings.
* **`frontmatter.name`**: 1 to 64 lowercase letters, digits, and single inner hyphens, matching the last folder in `uri`. Don't use `anthropic-skills`. The name is reserved, and Claude can hide all your skills if one of them uses it.
* **`resources`**: each file in the skill's folder once, including `SKILL.md`, with a `uri` such as `skill://pdf/templates/form.md`. Don't send `"dynamic"`.
* **`digest` and `size`**: `sha256:` with 64 lowercase hex digits, and the byte count
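
If you don't use an SDK helper, one way to apply these rules is to build each entry from the skill's folder. This is a minimal sketch with a hypothetical `build_entry` function. It assumes that you already have the parsed frontmatter, that URIs take the form `skill://<name>/<path>`, that letters in names are ASCII, and that file names need no URI escaping.

```python
import hashlib
import re
from pathlib import Path

# Runs of lowercase ASCII letters and digits, joined by single hyphens.
NAME_RE = re.compile(r"[a-z0-9]+(?:-[a-z0-9]+)*")


def build_entry(folder: Path, frontmatter: dict) -> dict:
    """Hypothetical helper: build one skills/list entry from a skill folder."""
    name = frontmatter["name"]
    if len(name) > 64 or not NAME_RE.fullmatch(name):
        raise ValueError(f"invalid skill name: {name!r}")
    if name == "anthropic-skills":
        raise ValueError("anthropic-skills is reserved")
    if name != folder.name:
        raise ValueError("name must match the skill's folder")
    if not (folder / "SKILL.md").is_file():
        raise ValueError("SKILL.md is missing")

    resources = []
    # rglob visits each path once; sorting keeps the list order stable.
    for path in sorted(folder.rglob("*")):
        if not path.is_file():
            continue
        data = path.read_bytes()
        relative = path.relative_to(folder).as_posix()
        resources.append({
            # Assumption: relative needs no URI escaping.
            "uri": f"skill://{name}/{relative}",
            # hexdigest() returns 64 lowercase hex digits.
            "digest": "sha256:" + hashlib.sha256(data).hexdigest(),
            # Count bytes, not characters.
            "size": len(data),
        })

    return {
        "uri": f"skill://{name}/SKILL.md",
        "frontmatter": frontmatter,
        "resources": resources,
    }
```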

Claude uses a loaded skill's file only if you listed it and its bytes match the listed `digest` and `size`. In `SKILL.md`, name other files with plain relative paths, such as `templates/form.md`.
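
You can catch a file that `SKILL.md` names but the entry doesn't list. This sketch assumes that `SKILL.md` names files with inline Markdown links, and that a relative path maps to a URI by joining it to the skill's folder. The `unlisted_links` function is hypothetical.

```python
import re
from urllib.parse import urlsplit

# Assumption: files are named as inline links. Captures the target up to any #fragment.
LINK_RE = re.compile(r"\]\(([^)\s#]+)")


def unlisted_links(entry: dict, skill_md: str) -> list[str]:
    """Hypothetical check: return relative link targets missing from resources."""
    # skill://pdf/SKILL.md becomes skill://pdf
    base = entry["uri"].rsplit("/", 1)[0]
    listed = {resource["uri"] for resource in entry["resources"]}

    missing = []
    for target in LINK_RE.findall(skill_md):
        # Skip absolute URLs such as https:// links.
        if urlsplit(target).scheme:
            continue
        if f"{base}/{target}" not in listed:
            missing.append(target)
    return missing
```

The join doesn't normalize paths, so the check also flags a path that isn't plain, such as `./templates/form.md`.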

### Write the frontmatter

The entry's `frontmatter` must have the same fields and values as the frontmatter in `SKILL.md`. In that file, follow these rules:

* **Types**: quote text that YAML can read as another type, such as `"yes"`, `"12:30"`, or `"0755"`
* **Characters**: leave out YAML anchors, and keep `---` out of values. Put a space after `&`, unless it's inside a word such as `R&D`.
* **Ignored fields**: Claude ignores fields such as `allowed-tools`, `hooks`, and `model`. Keep them in the entry anyway.
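
One way to keep the file and the entry in step is to generate the header from the same dictionary that you put in the entry. This is a minimal sketch, assuming flat frontmatter where every value is a string. The `render_skill_md` function is hypothetical. It writes each value as a JSON string, which YAML reads as a double-quoted string.

```python
import json
import re

# An & is allowed before a space, or between two word characters as in R&D.
SAFE_AMPERSAND = re.compile(r"&(?= )|(?<=\w)&(?=\w)")


def render_skill_md(frontmatter: dict[str, str], body: str) -> str:
    """Hypothetical helper. Assumes flat frontmatter with string values only."""
    lines = ["---"]
    for key, value in frontmatter.items():
        if "---" in value:
            raise ValueError(f"{key}: keep --- out of values")
        if value.count("&") != len(SAFE_AMPERSAND.findall(value)):
            raise ValueError(f"{key}: put a space after &")
        # Quoting every value keeps text such as yes or 0755 a string.
        lines.append(f"{key}: {json.dumps(value, ensure_ascii=False)}")
    lines.append("---")
    return "\n".join(lines) + "\n\n" + body
```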

## Limits on skills

Stay within these limits:

* **List**: 100 skills and 512 KiB per server
* **Skill**: 512 files and 16 MiB
* **`SKILL.md`**: 1 MB, with up to 32 KiB of frontmatter, measured as JSON
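
You can check these limits from the entries alone. This sketch assumes that 1 MB means 1,000,000 bytes, which is the stricter reading, and that the list and frontmatter sizes are the byte length of their JSON. Claude may serialize differently, so leave some margin. The function names are hypothetical.

```python
import json

KIB = 1024
MIB = 1024 * KIB


def json_size(value) -> int:
    """Assumed measure: byte length of Python's default JSON serialization."""
    return len(json.dumps(value).encode("utf-8"))


def limit_errors(entries: list[dict]) -> list[str]:
    """Hypothetical check: return one message per exceeded limit."""
    errors = []
    if len(entries) > 100:
        errors.append("list: more than 100 skills")
    if json_size(entries) > 512 * KIB:
        errors.append("list: more than 512 KiB")

    for entry in entries:
        uri = entry["uri"]
        resources = entry["resources"]
        if len(resources) > 512:
            errors.append(f"{uri}: more than 512 files")
        if sum(r["size"] for r in resources) > 16 * MIB:
            errors.append(f"{uri}: more than 16 MiB")
        # The SKILL.md resource has the same uri as the entry.
        # Assumption: 1 MB is 1,000,000 bytes.
        if any(r["uri"] == uri and r["size"] > 1_000_000 for r in resources):
            errors.append(f"{uri}: SKILL.md is more than 1 MB")
        if json_size(entry["frontmatter"]) > 32 * KIB:
            errors.append(f"{uri}: frontmatter is more than 32 KiB")
    return errors
```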

### Limits on scanned skills

Anthropic [scans skills](https://code.claude.com/docs/en/mcp#safety-of-mcp-skills) from [directory](/docs/connectors/directory) connectors, and from custom connectors in Enterprise organizations that have security scanning turned on.

When you change, add, or remove a file, the skill gets a new version. When Claude tries to load that version, the scan starts and fetches the listed files from your server. Claude can't load the version until the scan finishes, and the scan can block it. A scan can take several minutes.
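
Before a deploy, you can estimate which skills will wait for a scan by comparing the old and new lists. This sketch assumes that a skill gets a new version when its file URIs or digests change. It isn't Anthropic's versioning logic, and `changed_skills` is a hypothetical name.

```python
def changed_skills(old: list[dict], new: list[dict]) -> list[str]:
    """Hypothetical check: return the uri of each new or changed skill."""

    def files(entry: dict) -> dict[str, str]:
        # Assumption: this uri-to-digest map identifies a version.
        return {r["uri"]: r["digest"] for r in entry["resources"]}

    before = {entry["uri"]: files(entry) for entry in old}
    # A changed, added, or removed file makes the maps differ.
    # A skill missing from old compares against None, so it counts as new.
    return [entry["uri"] for entry in new if before.get(entry["uri"]) != files(entry)]
```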

Keep scanned skills within these limits:

* **Time**: return all the listed files in less than 55 seconds in total
* **Files**: leave out archives, compiled or minified code, and system files such as `.DS_Store`
* **Paths**: 400 bytes and 10 segments, including the skill's folder. Use letters, digits, `.`, `-`, and `_`.
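
The file and path rules can be sketched as a check on each path. The sketch assumes that a path starts at the skill's folder, that the file name counts as a segment, and that letters are ASCII. The blocked names and suffixes, other than `.DS_Store`, are illustrative guesses and not the scanner's list.

```python
import re

# Assumption: "letters" means ASCII letters.
SEGMENT_RE = re.compile(r"[A-Za-z0-9._-]+")

# Illustrative examples only; the scanner may reject other files.
BLOCKED_NAMES = {".DS_Store", "Thumbs.db"}
BLOCKED_SUFFIXES = (
    ".zip", ".tar", ".gz",          # archives
    ".pyc", ".class", ".exe",       # compiled code
    ".min.js", ".min.css",          # minified code
)


def path_errors(path: str) -> list[str]:
    """Hypothetical check for a path such as pdf/templates/form.md."""
    errors = []
    segments = path.split("/")
    if len(path.encode("utf-8")) > 400:
        errors.append("more than 400 bytes")
    # The count includes the skill's folder and, by assumption, the file name.
    if len(segments) > 10:
        errors.append("more than 10 segments")
    if not all(SEGMENT_RE.fullmatch(segment) for segment in segments):
        errors.append("unsupported character")
    name = segments[-1]
    if name in BLOCKED_NAMES or name.lower().endswith(BLOCKED_SUFFIXES):
        errors.append("file type to leave out")
    return errors
```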

## Test your skills

For a server that you add directly, such as with `claude mcp add`, Claude Code skips the [32 KiB frontmatter limit](#limits-on-skills) and the [limits on scanned skills](#limits-on-scanned-skills). Claude also skips the limits on scanned skills for a custom connector, unless your Enterprise organization has security scanning turned on. Check both sets of limits yourself.
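
The 55-second limit depends on how fast your deployed server responds, so measure it against that server. This is a minimal sketch, assuming you supply a `read` function that calls `resources/read` for one URI. Fetching the files one at a time is also an assumption, since the scan's request pattern may differ.

```python
import time
from collections.abc import Callable

SCAN_BUDGET_SECONDS = 55


def time_fetch(entry: dict, read: Callable[[str], object]) -> tuple[float, bool]:
    """Hypothetical check: return the elapsed seconds and whether they fit the budget."""
    # monotonic() isn't affected by system clock changes.
    start = time.monotonic()
    for resource in entry["resources"]:
        # Assumption: read() sends resources/read and waits for the result.
        read(resource["uri"])
    elapsed = time.monotonic() - start
    return elapsed, elapsed < SCAN_BUDGET_SECONDS
```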

After a connector starts to serve revision 2026-07-28, its skills can take a day to appear. A changed list can take hours to appear in chats.

**1. Add your server**

In your terminal, run these commands with your server's URL:

```bash
claude mcp add --transport http docs https://mcp.example.com/mcp
claude --debug=mcp
```

**2. Check the list**

At the Claude Code prompt, enter `/mcp`, select **docs**, and look for **Protocol** 2026-07-28 and **View skills**. The [debug log](https://code.claude.com/docs/en/debug-your-config#check-mcp-servers) names dropped entries.

**3. Load a skill**

At the Claude Code prompt, enter `/docs:<skill>`. A failed check names the size, checksum (`digest`), or header (frontmatter). After a fix or an edit, restart your server. Then enter `/mcp`, select **docs**, and select **Reconnect**.

**4. Test as a connector**

[Add a custom connector](/docs/connectors/building/testing#test-in-claude-as-a-custom-connector), start a new [chat that loads skills](#where-your-skills-load), and ask Claude to use the skill. Allow the skill if Claude asks. Your server receives `skills/get`.
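
To find which file causes a failed load in step 3, you can approximate the size, checksum, and header checks locally. This sketch assumes that `files` maps each listed URI to the bytes your server returns, and that you pass in a YAML parser, such as `yaml.safe_load` from PyYAML. Claude's parser may read some values differently. The `failed_checks` function is hypothetical.

```python
import hashlib
from collections.abc import Callable


def failed_checks(
    entry: dict,
    files: dict[str, bytes],
    parse_yaml: Callable[[str], object],
) -> list[str]:
    """Hypothetical check. files and parse_yaml are supplied by the caller."""
    failures = []
    for resource in entry["resources"]:
        data = files[resource["uri"]]
        if len(data) != resource["size"]:
            failures.append(f"size: {resource['uri']}")
        if "sha256:" + hashlib.sha256(data).hexdigest() != resource["digest"]:
            failures.append(f"checksum: {resource['uri']}")

    # With --- kept out of values, the first two markers enclose the frontmatter.
    parts = files[entry["uri"]].decode("utf-8").split("---", 2)
    has_header = len(parts) == 3 and parts[0] == ""
    if not has_header or parse_yaml(parts[1]) != entry["frontmatter"]:
        failures.append(f"header: {entry['uri']}")
    return failures
```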

## Next steps

* [Troubleshoot MCP skills](https://code.claude.com/docs/en/mcp#troubleshoot-mcp-skills): find the cause when your skills don't show or don't load
* [Create custom skills](/docs/skills/how-to): write the `SKILL.md` file and its resources