# Submit a connector to the directory
Source: https://claude.com/docs/connectors/building/submission

Submit a remote MCP server or MCP App to the Connectors Directory through the developer portal: requirements, screenshot specs, and what each step asks for.

You submit a remote MCP server to the [Connectors Directory](/docs/connectors/directory) through the developer portal at [claude.ai/directory/manage](https://claude.ai/directory/manage), where you choose **MCP connector**.

This page is for connector authors who are ready to submit. It starts with a [checklist](#pre-submission-checklist-for-connectors), then covers [where to submit your connector](#choose-where-to-submit-your-connector), the [requirements every submission must meet](#meet-the-submission-requirements), and [what to have ready for each step of the portal](#submit-through-the-developer-portal). [Connector review criteria](/docs/connectors/building/review-criteria) explains what reviewers look for in your tools and server, so read it alongside the checklist.

> [!NOTE]
>
> If you're submitting a plugin rather than a connector, see [Submit a plugin](/docs/plugins/submit) instead.

## Pre-submission checklist for connectors

Work through this list before you open the portal. Each item links to where it is explained, and the rest of this page covers the requirements and the portal steps in detail.

* **Your server is remote and reachable over HTTPS**: the portal asks for an `https://` URL. A local server can't be submitted on its own; include it in a [plugin](/docs/plugins/submit) instead
* **Authentication works for Claude's client**: OAuth 2.0 if your tools act on a user's account, or no authentication for public data, as [Authentication for connectors](/docs/connectors/building/authentication) describes. You don't need Verified status or any separate approval for authentication to work
* **Every tool has a `title` and a `readOnlyHint` or `destructiveHint` annotation**: the portal flags tools that are missing them, and [review criteria](/docs/connectors/building/review-criteria#design-tools-that-pass-review) explain how reviewers read tool names and descriptions
* **You've tested it in Claude**: add the server as a [custom connector](/docs/connectors/building/testing#test-in-claude-as-a-custom-connector) and call each tool from a conversation; the portal's **Test & launch** step asks you to confirm this
* **You have the listing materials**: documentation URL, privacy policy URL, support contact, an icon, and, for an [MCP App](/docs/connectors/building/mcp-apps/getting-started), the [carousel screenshots](#carousel-screenshots-for-mcp-apps)
* **Your account can submit**: any paid Claude plan. See [who can submit](/docs/directory/publish#confirm-you-can-submit-to-the-directory)
* **If a plugin of yours points at this server, submit the server anyway**: the connector listing gives your organization the server's details, authentication configuration, and dashboard, and lets you pair it with the plugin. See [Submit your plugin, and your MCP server as a connector](/docs/directory/publish#submit-your-plugin-and-your-mcp-server-as-a-connector)

Then open the [developer portal](https://claude.ai/directory/manage), select **Submit new**, and choose **MCP connector**.

## Choose where to submit your connector

A connector submission is an MCP server, and where you submit it depends on whether the server is remote or local:

* **Remote MCP servers**: internet-hosted servers that provide tools and data to Claude. Submit them through the [developer portal](https://claude.ai/directory/manage) and choose **MCP connector**
* **MCP Apps**: remote MCP servers that [surface interactive UI](/docs/connectors/building/mcp-apps/getting-started). Submit them through the portal as remote servers, and include [carousel screenshots](#carousel-screenshots-for-mcp-apps) for the directory listing
* **Local MCP servers**: desktop extension listings in the directory are deprecated, and the directory no longer accepts local servers packaged as [MCP Bundles (MCPB)](/docs/connectors/building/mcpb). To distribute a local server through the directory, include it in a [plugin](/docs/plugins/submit)

Skills aren't a standalone submission type. Bundle them in a [plugin](/docs/plugins/submit).

Anyone on a paid Claude plan can submit through the portal. [Who can submit to the directory](/docs/directory/publish#confirm-you-can-submit-to-the-directory) has the plan, role, and organization requirements, which are the same for connectors and plugins.

## Meet the submission requirements

Every connector in the directory must comply with the directory terms and meet a fixed set of security, annotation, authentication, privacy, and documentation requirements. MCP Apps add screenshot requirements, and connectors that open external links can add an allowlist.

### Directory terms

All servers in the directory must comply with:

* [Anthropic Software Directory Terms](https://support.claude.com/en/articles/13145338-anthropic-software-directory-terms)
* [Anthropic Software Directory Policy](https://support.claude.com/en/articles/13145358-anthropic-software-directory-policy)

By submitting a connector, you also agree to:

* Maintain your connector's security and functionality
* Respond to security issues promptly
* Provide accurate descriptions and documentation

### Requirements for every connector

All MCP connectors submitted to the directory must meet these requirements:

* **Security**: meet Anthropic's security standards
* **Tool annotations**: every tool includes a `title` and the applicable `readOnlyHint` or `destructiveHint`
* **Authentication**: use OAuth 2.0 for authenticated services
* **Privacy policy**: local connectors must include a privacy policy, as [Privacy policy for local connectors](#privacy-policy-for-local-connectors) describes
* **Documentation**: provide clear setup and usage instructions

If your connector opens external links, also provide your [allowed link URIs](#allowed-link-uris) so users aren't prompted to confirm each one.
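The tool annotation requirement is one you can check locally. The following is a minimal sketch, not the portal's own check: the two tools and the `annotation_problems` helper are hypothetical, and each tool's `title` sits inside `annotations`.

```python
# Hypothetical tools, in the shape of entries from an MCP `tools/list` result.
TOOLS = [
    {
        "name": "search_notes",
        "description": "Find notes that contain a phrase.",
        "inputSchema": {
            "type": "object",
            "properties": {"query": {"type": "string"}},
            "required": ["query"],
        },
        # Only reads data.
        "annotations": {"title": "Search notes", "readOnlyHint": True},
    },
    {
        "name": "delete_note",
        "description": "Permanently delete a note.",
        "inputSchema": {
            "type": "object",
            "properties": {"id": {"type": "string"}},
            "required": ["id"],
        },
        # Writes data, and the change removes something.
        "annotations": {"title": "Delete note", "readOnlyHint": False, "destructiveHint": True},
    },
]


def annotation_problems(tool: dict) -> list[str]:
    """Hypothetical helper: list what a tool is missing."""
    annotations = tool.get("annotations", {})
    problems = []
    if not annotations.get("title"):
        problems.append("missing title")
    # Test for key presence, because False is a meaningful hint value.
    if "readOnlyHint" not in annotations and "destructiveHint" not in annotations:
        problems.append("missing readOnlyHint or destructiveHint")
    return problems


for tool in TOOLS:
    print(tool["name"], annotation_problems(tool) or "ok")
```

A check like this catches only missing fields. Whether each hint accurately describes what the tool does is still up to you.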

### Privacy policy for local connectors

Local connectors must include:

* A "Privacy Policy" section in `README.md`
* A `privacy_policies` array in `manifest.json`, for `manifest_version` 0.2 and later
* HTTPS URLs for each privacy policy
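These three items can be checked before packaging. The sketch below assumes that `manifest_version` is a dotted string, that `privacy_policies` holds URL strings, and that the README section is a Markdown heading. The `privacy_problems` helper and the sample values are hypothetical.

```python
import re
from urllib.parse import urlsplit


def privacy_problems(manifest: dict, readme: str) -> list[str]:
    """Hypothetical helper: report missing privacy policy items."""
    problems = []

    # Assumption: the section is a Markdown heading of any level.
    if not re.search(r"^#{1,6}\s+Privacy Policy\b", readme, re.MULTILINE | re.IGNORECASE):
        problems.append("README.md has no Privacy Policy section")

    # Assumption: a dotted string such as "0.2". Comparing integer tuples
    # sorts "0.10" after "0.2".
    version = tuple(int(part) for part in manifest["manifest_version"].split("."))
    policies = manifest.get("privacy_policies", [])
    if version >= (0, 2) and not policies:
        problems.append("manifest.json has no privacy_policies entries")

    # Assumption: each entry is a URL string. Require https and a hostname.
    for url in policies:
        parts = urlsplit(url)
        if parts.scheme != "https" or not parts.hostname:
            problems.append(f"not an HTTPS URL: {url}")
    return problems


# Hypothetical manifest excerpt and README text.
manifest = {
    "manifest_version": "0.2",
    "privacy_policies": ["https://example.com/privacy"],
}
readme = "# My connector\n\n## Privacy Policy\n\nSee https://example.com/privacy.\n"
print(privacy_problems(manifest, readme))
```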

The privacy policy must cover:

* Data collection practices
* Usage and storage
* Third-party sharing
* Data retention
* Contact information

> [!WARNING]
>
> Missing or incomplete privacy policies result in immediate rejection.

### Allowed link URIs

If your connector uses the `ui/open-link` capability to open URLs in the user's browser or native apps, provide the list of link targets your server will request. Claude uses this list to suppress the **Open external link** confirmation prompt for destinations you've declared. Links to any other web destination still work, but users are asked to confirm before the link opens.

The allowed link URIs list is optional. If you omit it, users see a confirmation prompt each time your connector opens a web link.

Provide each entry in one of these forms:

* **HTTPS origin**: `https://example.com`. Only the scheme and hostname are matched; paths, ports, and query strings are ignored. An entry doesn't cover subdomains, so list each one, such as `https://app.example.com` and `https://docs.example.com`
* **Custom URI scheme**: `myapp:` for deep links into a native app you own. Only the scheme is matched. Claude Desktop doesn't open these links

You, the submitting organization, must own every origin and scheme you list. You may not list third-party domains or URI schemes registered to apps you don't publish, and entries you don't own are removed during review. [Open external links from MCP Apps](/docs/connectors/building/mcp-apps/external-links) explains how Claude matches entries and when the prompt still appears.
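To confirm that your list covers the links your server opens, you can model the two matching rules above. This is a rough sketch of those rules, not Claude's implementation. The `is_declared` helper and the sample entries are hypothetical, and a match here doesn't guarantee that the prompt is skipped in every case.

```python
from urllib.parse import urlsplit

# Hypothetical allowed link URIs list.
ALLOWED = ["https://example.com", "https://app.example.com", "myapp:"]


def matches(url: str, entry: str) -> bool:
    """Hypothetical helper: compare one link against one entry."""
    target, allowed = urlsplit(url), urlsplit(entry)
    if target.scheme != allowed.scheme:
        return False
    if allowed.scheme == "https":
        # `hostname` excludes the port, path, and query string. Exact
        # equality means subdomains don't match their parent domain.
        return target.hostname == allowed.hostname
    # Assumption: plain http isn't a valid entry form, so it never matches.
    # Any other scheme is treated as a custom scheme, matched on scheme alone.
    return allowed.scheme != "http"


def is_declared(url: str, entries: list[str]) -> bool:
    """Hypothetical helper: True if any entry covers the link."""
    return any(matches(url, entry) for entry in entries)


print(is_declared("https://example.com:8443/a?b=1", ALLOWED))  # True
print(is_declared("https://docs.example.com/", ALLOWED))       # False
print(is_declared("myapp://notes/42", ALLOWED))                # True
```

The second link isn't covered because `docs.example.com` is a subdomain with no entry of its own.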

### Carousel screenshots for MCP Apps

An MCP App submission includes screenshots for its directory listing carousel. Prepare them to these specifications:

* **Format**: PNG
* **Width**: at least 1000px
* **Count**: 3–5 images
* **Crop**: to the app response only, without the prompt in the image
* **Aspect ratio**: any
* **Paired prompts**: provide the prompt text separately for each screenshot
* **Mobile**: no separate mobile assets are required, and one batch covers all surfaces
* **Video or GIF**: not accepted

A carousel template is available in the [Anthropic MCP Apps Figma community file](https://www.figma.com/community/file/1597641111449594397/mcp-apps-for-claude).
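The format, width, count, and paired-prompt specifications can be checked with a short script. The sketch below reads the width from the PNG header. The helper names and the convention of keying prompts by file name are assumptions for illustration, and the crop still needs a visual check.

```python
import struct
from pathlib import Path

PNG_SIGNATURE = b"\x89PNG\r\n\x1a\n"


def png_width(data: bytes) -> int:
    """Return the pixel width, or raise ValueError if the data isn't PNG."""
    # A PNG starts with an 8-byte signature, followed by the IHDR chunk:
    # 4-byte length, 4-byte type, then a big-endian 4-byte width.
    if len(data) < 20 or data[:8] != PNG_SIGNATURE or data[12:16] != b"IHDR":
        raise ValueError("not a PNG file")
    return struct.unpack(">I", data[16:20])[0]


def screenshot_problems(images: dict[str, bytes], prompts: dict[str, str]) -> list[str]:
    """Hypothetical helper: both arguments are keyed by file name."""
    problems = []
    if not 3 <= len(images) <= 5:
        problems.append(f"expected 3-5 images, found {len(images)}")
    for name, data in sorted(images.items()):
        try:
            if png_width(data) < 1000:
                problems.append(f"{name}: narrower than 1000px")
        except ValueError as error:
            problems.append(f"{name}: {error}")
        # Each screenshot needs its prompt text supplied separately.
        if not prompts.get(name, "").strip():
            problems.append(f"{name}: no paired prompt")
    return problems


def load_images(folder: str) -> dict[str, bytes]:
    """Hypothetical helper: read every file, so non-PNG files are reported too."""
    return {p.name: p.read_bytes() for p in Path(folder).iterdir() if p.is_file()}
```

Call it as `screenshot_problems(load_images("screenshots"), prompts)`, where `screenshots` is a hypothetical folder name and `prompts` maps each file name to its prompt text.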

### Detail card description

You write the detail card description in the submission portal, and Anthropic can't edit it. The disclaimer text shown on connector cards is general and not customizable per partner.

## Submit through the developer portal

The developer portal at [claude.ai/directory/manage](https://claude.ai/directory/manage) takes your submission in a series of steps. Before you open it, have these ready:

* Your documentation URL, privacy policy URL, and support contact
* Your connector's icon
* Carousel screenshots, if you're submitting an MCP App, per the [screenshot specifications](#carousel-screenshots-for-mcp-apps)

Your progress saves automatically in your browser as you move between steps, so within a browser session you can return to earlier steps without losing work. Each step asks for the following:

**1. Connection**

Connect the server you're submitting by pasting its `https://` URL or choosing a custom connector you've already added to Claude. If your users connect to different URLs, select **Users connect to different URLs** and choose **Multiple URLs** or **URL pattern**. A listing that uses one of these options can be published only once it has the **Verified** label, as [Servers with per-customer URLs](/docs/connectors/building/authentication#servers-with-per-customer-urls) explains.

**2. Tools**

Your server's tools, prompts, and resources sync automatically from the connected server, grouped by whether their annotations declare them read-only or write. If any tools are flagged for missing titles or annotations, fix them on your server before submitting.
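To preview roughly how your tools might be grouped, you can sort them by their annotations. This sketch follows the review criteria, which ask for `readOnlyHint: true` on read-only tools and `destructiveHint: true` on tools that modify or delete data; the portal's exact logic may differ. The `group_tools` helper, the group names, and the sample tools are hypothetical.

```python
def group_tools(tools: list[dict]) -> dict[str, list[str]]:
    """Hypothetical helper: bucket tool names by their declared hints."""
    groups = {"read_only": [], "write": [], "undeclared": []}
    for tool in tools:
        annotations = tool.get("annotations", {})
        if annotations.get("readOnlyHint") is True:
            key = "read_only"
        elif annotations.get("destructiveHint") is True:
            # The tool modifies or deletes data.
            key = "write"
        else:
            # Neither hint is true, so fix this tool on the server.
            key = "undeclared"
        groups[key].append(tool["name"])
    return groups


# Hypothetical tools, trimmed to the fields this check reads.
tools = [
    {"name": "list_orders", "annotations": {"readOnlyHint": True}},
    {"name": "add_comment", "annotations": {"destructiveHint": True}},
    {"name": "sync"},
]
print(group_tools(tools))
```

If a tool lands in a group you didn't expect, its annotations probably don't describe what it does.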

**3. Listing**

The public-facing listing:

* Server name, up to 100 characters
* One-liner, up to 200 characters
* Description, up to 2,000 characters
* One to five categories
* Documentation URL, privacy policy URL, and support contact
* Icon
* URL slug for your listing page

The slug is permanent once published.
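If you draft the listing copy outside the portal, you can check it against these limits first. In this minimal sketch the field names and sample values are hypothetical.

```python
# Limits from the Listing step. The keys are hypothetical field names.
MAX_LENGTH = {"name": 100, "one_liner": 200, "description": 2000}


def listing_problems(listing: dict) -> list[str]:
    """Hypothetical helper: report empty or over-limit listing fields."""
    problems = []
    for field, limit in MAX_LENGTH.items():
        length = len(listing.get(field, ""))
        if length == 0:
            problems.append(f"{field} is empty")
        elif length > limit:
            problems.append(f"{field} is {length - limit} over the limit")
    if not 1 <= len(listing.get("categories", [])) <= 5:
        problems.append("choose one to five categories")
    return problems


# Hypothetical draft listing.
draft = {
    "name": "Example Notes",
    "one_liner": "Search and organize your notes from Claude.",
    "description": "Find notes by phrase and file them into folders.",
    "categories": ["Productivity"],
}
print(listing_problems(draft))
```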

**4. Use cases**

The primary use cases, what users need before they can connect (such as accounts, plans, or other setup), and whether the connector reads data, writes data, or both.

**5. Company**

Company name and website, plus a primary contact for review updates.

**6. Authentication**

In the **How users authenticate** section, choose whether users must sign in under **Authentication requirement**, and how they sign in under **Authentication methods**. Choose **Required when the server asks** if your server starts without sign-in and only some tools need it. To have Anthropic hold your OAuth client, enter its client ID and secret here, as [Enter your OAuth client in the developer portal](/docs/connectors/building/authentication#enter-your-oauth-client-in-the-developer-portal) describes. [Authentication for connectors](/docs/connectors/building/authentication) covers each option.

If you chose **URL pattern** in the Connection step, Anthropic-held client credentials can't be used. If you chose **Multiple URLs**, a custom connection can't be used.
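The URL option you pick in the Connection step affects both authentication and publishing, so it can help to see the rules together. This sketch encodes only the restrictions stated on this page; the option identifiers are hypothetical labels, not portal values, and the method identifiers are the authentication types from Authentication for connectors.

```python
# Hypothetical URL option labels -> authentication types each one rules out.
UNAVAILABLE = {
    "single_url": set(),
    "multiple_urls": {"custom_connection"},
    "url_pattern": {"oauth_anthropic_creds"},
}


def conflicts(url_option: str, methods: set[str]) -> list[str]:
    """Hypothetical helper: chosen methods the URL option doesn't allow."""
    return sorted(methods & UNAVAILABLE[url_option])


def publish_needs_verified(url_option: str) -> bool:
    """Both per-customer URL options require the Verified label to publish."""
    return url_option != "single_url"


print(conflicts("url_pattern", {"oauth_anthropic_creds"}))  # ['oauth_anthropic_creds']
print(publish_needs_verified("multiple_urls"))              # True
```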

**7. Data handling**

Whether the underlying API is your own, proxied from a partner with permission, or owned by a third party you don't control, and whether the connector handles personal health data or sponsored content.

**8. Test & launch**

Confirmation that you've run every tool yourself, either through MCP Inspector or as a custom connector in Claude. Don't put credentials in the portal. If your listing goes to [Verified review](/docs/connectors/building/testing#prepare-a-test-account-for-verified-review), a reviewer asks for test access by email.
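One way to confirm you haven't skipped a tool is to compare the tools your server lists with the calls it received during testing. This sketch assumes your server logs incoming JSON-RPC requests as parsed objects; the `untested_tools` helper, the tool names, and the log entries are hypothetical.

```python
def untested_tools(tools: list[dict], requests: list[dict]) -> list[str]:
    """Hypothetical helper: listed tools that never received a call."""
    # MCP invokes a tool with method "tools/call" and the name in params.
    called = {
        request["params"]["name"]
        for request in requests
        if request.get("method") == "tools/call"
    }
    return sorted({tool["name"] for tool in tools} - called)


# Hypothetical `tools/list` entries and a hypothetical request log.
listed = [{"name": "search_notes"}, {"name": "delete_note"}]
log = [
    {"jsonrpc": "2.0", "id": 1, "method": "tools/list"},
    {
        "jsonrpc": "2.0",
        "id": 2,
        "method": "tools/call",
        "params": {"name": "search_notes", "arguments": {"query": "budget"}},
    },
]
print(untested_tools(listed, log))  # ['delete_note']
```

This shows only that each tool was called, so check the results of those calls as well.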

**9. Compliance**

Seven policy acknowledgments covering the directory guidelines, first-party API usage, financial transactions, AI media generation, prompt injection, conversation data collection, and public documentation. All seven are required.

**10. Review and submit**

Everything you've entered, for a final check before you submit. Any quality warnings, such as very short answers, appear here and are shared with the review team alongside your submission.

## After you submit

Anthropic scans your submission automatically for policy compliance and, by default, approves it as a Community connector. To list an approved connector in the directory, select **Publish** on its page in the portal. If you don't see **Publish**, ask an organization Owner, or anyone with the **Directory** permission, to publish it. A listing that uses an option under **Users connect to different URLs** can be published only once it has the **Verified** label.

Some submissions also get a review from a person, and those review times vary with queue volume. The portal is always open for new submissions. Your submission's status and any reviewer feedback appear in the portal at [claude.ai/directory/manage](https://claude.ai/directory/manage), and [Track your directory submission](/docs/directory/submission-status#mcp-connector-statuses) explains what each status in the portal means. [Manage your directory listing](/docs/connectors/building/managing-your-listing) covers reviewer feedback, listing edits, and the server health and usage metrics you get after publication.

For escalations, email `mcp-review@anthropic.com`.

If a submission is stuck, [Contact Anthropic about a submission](/docs/directory/submission-status#contact-anthropic-about-a-submission) gives the channel for an MCP connector.

## Next steps

* [Manage your directory listing](/docs/connectors/building/managing-your-listing): track review status, respond to reviewer feedback, and edit your listing
* [After publishing](/docs/connectors/building/after-publishing): release updates to your server, and delist
* [Connector verification](/docs/connectors/verification#list-your-own-connector): see how a Community listing becomes Verified and what each label means to users