# Test your connector
Source: https://claude.com/docs/connectors/building/testing

Test your MCP server against Claude as a custom connector before you submit it to the directory, including a local server exposed through a tunnel.

You test an MCP server against the real Claude client by adding it to Claude as a custom connector. There is no separate staging environment, so you test in production. Custom connectors use the same runtime as directory connectors, with exceptions for MCP Apps, [file transfers](/docs/connectors/building/files), and [skill scanning](/docs/connectors/building/skills#limits-on-scanned-skills). While you test, expect a custom connector's views to [lose some device features](/docs/connectors/building/mcp-apps/embedded-sites#device-features-in-views-that-embed-sites), such as the camera. What works as a custom connector will also work after publication, except for features that read your directory listing or that aren't available to every organization.

For example, where embedded sites are available for custom connectors, a [website embedded in an MCP App](/docs/connectors/building/mcp-apps/embedded-sites#test-embedded-sites-with-a-custom-connector) loads during testing only after you allow it. After publication, it loads only if your listing is Verified and allows the website's origin. An MCP App's [entry point](/docs/connectors/building/mcp-apps/entry-points#conditions-for-showing-an-app-on-the-artifacts-page) can appear while you test and still stay hidden for people who install a Community listing. Claude [doesn't transfer files](/docs/connectors/building/files#test-in-claude-code) for a custom connector, so test file transfers with a connector added from your listing.

This page is for developers with a running server, whether it's deployed or still on your machine. It covers adding the server to Claude, validating it with MCP Inspector, detecting Claude as the client, and preparing a test account for Verified review. If a connection fails while you test, [Troubleshoot your connector](/docs/connectors/building/troubleshooting) walks through each error message.

## Test in Claude as a custom connector

To test your server the way users reach it, add it to Claude by URL as a custom connector, starting from the [Connectors directory](https://claude.ai/customize/connectors). On Team and Enterprise plans, an Owner adds the connector for the organization, so ask an Owner if you can't add one yourself. For the steps on each plan, see [Add a connector that isn't in the directory](/docs/connectors/custom/add-unlisted#add-a-connector-by-url).

Once the connector is added, check each of the following:

* **The connection**: the connector is in the list of [your connectors](https://claude.ai/customize/connectors/yours). If it shows **Connect** or **Reconnect**, sign-in didn't finish, and [Debug connection failures](#debug-connection-failures) covers the usual causes
* **Your tools**: open the connector's page and look under **Tool permissions**. Every tool your server advertises should be listed with the name and description you gave it, because those are what Claude reads when it decides to call a tool
* **A real call**: in a chat, turn the connector on from **+ > Connectors**, ask for something that needs one of your tools, and approve the call when Claude asks. Confirm on your server that the request arrived with the arguments you expected, and in Claude that the result reads well. [Use the connector in a conversation](/docs/connectors/getting-started#use-the-connector-in-a-conversation) shows what the user sees at each point
* **An MCP App**: while your app is open, Claude can mark the connector **Unverified**, in the conversation, in the side panel, and in full screen. The mark means that Anthropic hasn't verified the connector, not that your server has a fault. People who install your connector from a directory listing don't see it
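To confirm that a real call arrived with the arguments you expected, you can log incoming `tools/call` messages. This is a minimal sketch, assuming an Express-style server that parses the JSON body into `req.body` before the middleware runs. The names `describeToolCalls` and `logToolCalls`, and the `search` tool, are hypothetical.

```js theme={null}
// Hypothetical helper: returns one log line per tools/call message in a JSON-RPC body.
function describeToolCalls(body) {
  // Accept either a single message or an array of messages.
  const messages = Array.isArray(body) ? body : [body];
  return messages
    .filter((message) => message?.method === 'tools/call')
    .map((message) => {
      const args = JSON.stringify(message.params?.arguments ?? {});
      return `tools/call ${message.params?.name} ${args}`;
    });
}

// Hypothetical Express-style middleware. Assumes req.body is already parsed JSON.
function logToolCalls(req, res, next) {
  for (const line of describeToolCalls(req.body)) console.log(line);
  next();
}

// Example request for a hypothetical `search` tool.
const sampleCall = {
  jsonrpc: '2.0',
  id: 1,
  method: 'tools/call',
  params: { name: 'search', arguments: { query: 'invoices' } },
};
console.log(describeToolCalls(sampleCall)[0]); // tools/call search {"query":"invoices"}
```

Mount it ahead of your MCP route, for example with `app.use('/mcp', logToolCalls)` if your endpoint is `/mcp`. Tool arguments can contain user data, so consider removing the logging when you finish testing.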

### Test a local server

Claude reaches your server from Anthropic's infrastructure, so a server running on your machine needs a public URL. Expose it with a tunnel such as [Cloudflare Tunnel](https://developers.cloudflare.com/cloudflare-one/connections/connect-networks/) or `ngrok`, then add the tunnel URL as a custom connector. This is the recommended pattern for iterating on MCP Apps as well.

If your server uses the TypeScript SDK's `createMcpExpressApp()`, as the [quickstart server](/docs/connectors/building/quickstart) does, its DNS rebinding protection accepts only `localhost`, `127.0.0.1`, and `[::1]` in the `Host` header. A request that arrives with the tunnel's hostname in that header gets a `403` with `Invalid Host: <hostname>`, and the connection fails. While you test through the tunnel, add its hostname to `allowedHosts` in place of `abc123.example.com`:

```js theme={null}
const app = createMcpExpressApp({ allowedHosts: ['localhost', '127.0.0.1', 'abc123.example.com'] });
```
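If your tunnel's hostname changes between sessions, one option is to build the list from the tunnel URL instead of editing it each time. This is a minimal sketch, and both the `buildAllowedHosts` helper and the `TUNNEL_URL` environment variable are hypothetical names.

```js theme={null}
// The loopback hosts that the DNS rebinding protection accepts.
const LOCAL_HOSTS = ['localhost', '127.0.0.1', '[::1]'];

// Hypothetical helper: adds the tunnel's hostname only when a tunnel URL is given.
function buildAllowedHosts(tunnelUrl) {
  if (!tunnelUrl) return [...LOCAL_HOSTS];
  // URL.hostname drops the scheme, port, and path.
  return [...LOCAL_HOSTS, new URL(tunnelUrl).hostname];
}

console.log(buildAllowedHosts('https://abc123.example.com/mcp').join(', '));
// localhost, 127.0.0.1, [::1], abc123.example.com
```

Pass the result as `createMcpExpressApp({ allowedHosts: buildAllowedHosts(process.env.TUNNEL_URL) })`. With the variable unset, the list holds only the loopback hosts, so the tunnel's hostname doesn't linger in your code after testing.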

> [!WARNING]
>
> A tunnel exposes your local server to the public internet. Keep authentication enabled on your server while tunneling, and shut the tunnel down when you're done testing.

### Validate with MCP Inspector

Before connecting to Claude, use the [MCP Inspector](https://modelcontextprotocol.io/docs/tools/inspector) to verify protocol compliance, exercise your auth flow, and inspect tool schemas. Start your server, then run the Inspector in command-line mode from a terminal, replacing `http://localhost:3000/mcp` with your server's URL:

```bash theme={null}
npx @modelcontextprotocol/inspector --cli http://localhost:3000/mcp --transport http --method tools/list
```

The command lists the tools your server advertises. To call one, change `--method` to `tools/call`, name the tool with `--tool-name`, and pass its arguments with `--tool-arg`.
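Because Claude reads each tool's name and description when it decides what to call, it can help to check the `tools/list` output for gaps. This sketch assumes the Inspector prints the result as JSON with a `tools` array. The `findToolProblems` helper and the sample tools are hypothetical.

```js theme={null}
// Hypothetical helper: reports tools with a missing name or description, or a repeated name.
// Assumes the input is JSON text shaped like { "tools": [...] }.
function findToolProblems(jsonText) {
  const { tools = [] } = JSON.parse(jsonText);
  const problems = [];
  const seen = new Set();
  tools.forEach((tool, index) => {
    if (!tool.name) {
      problems.push(`tool at index ${index}: missing name`);
      return;
    }
    if (!tool.description?.trim()) problems.push(`${tool.name}: missing description`);
    if (seen.has(tool.name)) problems.push(`${tool.name}: duplicate name`);
    seen.add(tool.name);
  });
  return problems;
}

// Hypothetical output with one undescribed tool.
const sampleList = JSON.stringify({
  tools: [
    { name: 'search', description: 'Search records by keyword.' },
    { name: 'create_record' },
  ],
});
console.log(findToolProblems(sampleList).join('\n')); // create_record: missing description
```

Save the Inspector's output to a file and pass its contents to the function. An empty result means only that these basic fields are present, not that the descriptions are clear.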

## Detect Claude as the client

Claude identifies itself in the MCP `initialize` handshake through `clientInfo`, but the exact value depends on the surface and the request path. You may see `"name": "claude-ai"`, `"name": "Anthropic"` (sometimes with a service suffix), or `"name": "claude-code"`. The `clientInfo` field from one handshake looks like this:

```json theme={null}
{ "clientInfo": { "name": "Anthropic", "version": "1.0.0" } }
```

Don't gate behavior on an exact `name` or `version` string, because both vary across surfaces, request paths, and releases. Use `clientInfo` for telemetry and coarse feature detection only. It's also unauthenticated: any client can claim any name, so it must never feed an authorization decision.
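For telemetry, one approach is to map `clientInfo` to a coarse label by case-insensitive prefix. This is a minimal sketch based on the names listed above. The `clientLabel` helper and its labels are hypothetical, and it assumes any service suffix follows the name.

```js theme={null}
// Hypothetical helper: buckets clientInfo for logs and metrics only.
// Any client can send any name, so never use the result for authorization.
function clientLabel(clientInfo) {
  const name = String(clientInfo?.name ?? '').toLowerCase();
  if (name === '') return 'unknown';
  // Check the more specific prefix first.
  if (name.startsWith('claude-code')) return 'claude-code';
  // Prefix matching tolerates a trailing service suffix (assumed format).
  if (name.startsWith('claude') || name.startsWith('anthropic')) return 'claude';
  return 'other';
}

console.log(clientLabel({ name: 'Anthropic', version: '1.0.0' })); // claude
```

The helper ignores `version`, and an unrecognized name falls through to `other` rather than an error, so a new name shifts your metrics without breaking the connection.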

## Prepare a test account for Verified review

Community listings don't need a test account. Verified review includes a hands-on test, so if your connector needs sign-in, a reviewer emails you to ask for test access. Have a test or sandbox account ready, not a real customer account. Fill it with sample data so reviewers can exercise your tools end to end: list records, search data, and run write tools against existing resources. Don't put credentials in the developer portal.

## Debug connection failures

Use your server's logs and the MCP Inspector to diagnose connection failures. An `initialize` timeout commonly has one of these causes:

* **Slow OAuth endpoints**: keep discovery, registration, and token responses under ten seconds, as described in [endpoint latency](/docs/connectors/building/authentication#endpoint-latency)
* **Strict `Origin`-header validation**: an overly strict check rejects Anthropic's requests
* **Firewalls**: a firewall drops Anthropic's egress traffic
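The first cause can be checked in code. This sketch, which assumes Node.js 18 or later, times an OAuth endpoint against the ten-second limit. The helper `timeEndpoint` is hypothetical.

```js theme={null}
const LIMIT_MS = 10_000; // the ten-second limit for OAuth responses

// Hypothetical helper: times one request, including reading the body.
// fetchFn defaults to the global fetch and can be swapped out in tests.
async function timeEndpoint(url, init = {}, fetchFn = fetch) {
  const start = performance.now();
  const elapsed = () => Math.round(performance.now() - start);
  try {
    const res = await fetchFn(url, { ...init, signal: AbortSignal.timeout(LIMIT_MS) });
    await res.arrayBuffer();
    return { url, status: res.status, ms: elapsed() };
  } catch (err) {
    // Covers the timeout as well as DNS, TLS, and network failures.
    return { url, error: err.name, ms: elapsed() };
  }
}
```

Call `timeEndpoint` for each discovery, registration, and token URL, for example `timeEndpoint('https://auth.example.com/.well-known/oauth-authorization-server').then(console.log)` with your own hostname. Timings from your machine only approximate what Anthropic's infrastructure sees.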

If your infrastructure logs show `403 Forbidden` responses your application didn't generate, your CDN or WAF is likely blocking Anthropic's traffic. See [firewall or WAF blocks traffic from Anthropic](/docs/connectors/building/troubleshooting#firewall-or-waf-blocks-traffic-from-anthropic) for the fix.
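One way to spot these responses is to compare your edge logs with your application logs. This sketch assumes both logs share a request ID that you can export. The `findEdgeOnly403s` helper, the `requestId` and `status` fields, and the sample entries are hypothetical.

```js theme={null}
// Hypothetical helper: returns 403 entries from the edge log that never reached the app.
// Assumes both logs use the same requestId for the same request.
function findEdgeOnly403s(edgeLog, appLog) {
  const reachedApp = new Set(appLog.map((entry) => entry.requestId));
  return edgeLog.filter((entry) => entry.status === 403 && !reachedApp.has(entry.requestId));
}

// Hypothetical entries: r2 is a 403 from the app, r3 never reached the app.
const edgeLog = [
  { requestId: 'r1', status: 200 },
  { requestId: 'r2', status: 403 },
  { requestId: 'r3', status: 403 },
];
const appLog = [{ requestId: 'r1' }, { requestId: 'r2' }];

console.log(findEdgeOnly403s(edgeLog, appLog).map((entry) => entry.requestId).join(', ')); // r3
```

Entries in the result point to the CDN or WAF. A `403` that appears in both logs came from your own code, such as a `Host` or `Origin` check.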

For a structured walkthrough of the "Couldn't reach the MCP server" and "Authorization failed" errors, see [Troubleshoot your connector](/docs/connectors/building/troubleshooting). It includes DNS resolution checks, OAuth discovery diagnostics, and how to find the `ofid_` reference ID to include in a support request.

## Next steps

* [Troubleshoot your connector](/docs/connectors/building/troubleshooting): diagnose each error message Claude shows for a failed connection or tool call
* [Plugin structure and testing](/docs/plugins/build): bundle your tested connector with skills so people install both together
* [Publish to the directory](/docs/directory/publish): submit your connector for review and listing