# Troubleshoot your connector
Source: https://claude.com/docs/connectors/building/troubleshooting

Diagnose and resolve common connection, authorization, and tool-call failures for custom and directory MCP connectors

These errors appear in Claude, on claude.ai or in the desktop app, when someone uses your MCP server as a connector: either when they connect it and sign in, or later when Claude calls one of your tools in a conversation. You usually encounter them first while [testing your server as a custom connector](/docs/connectors/building/testing#test-in-claude-as-a-custom-connector) before you submit it, and your users see the same messages after it's listed. Each message has several possible causes on your side.

This page is for the developer of the MCP server. Start with the section for the message Claude showed:

* [Couldn't reach the MCP server](#couldn%E2%80%99t-reach-the-mcp-server): Claude can't complete the connection handshake with your server
* [Authorization with the MCP server failed](#authorization-with-the-mcp-server-failed): the OAuth flow starts but doesn't complete, or your server URL redirects to a different host
* [Unexpected error while invoking tool](#unexpected-error-while-invoking-tool): the connector is connected but a tool call fails

If none of the causes match, run the [diagnostic checklist](#diagnostic-checklist), then [report the problem to Anthropic](#report-the-problem-to-anthropic) with the reference ID from the error.

## Couldn't reach the MCP server

This error appears when Claude can't complete the connection handshake. Despite the wording, it isn't always a network failure. Work through these causes in the order listed.

### Hostname resolves to a private IP

claude.ai connectors run on Anthropic's infrastructure and reach your server over the public internet. Before making any request, Claude resolves your server's hostname and validates the result. If any resolved address isn't globally routable, Claude rejects the connection before any HTTP request leaves Anthropic's network. Your server's access logs see nothing, and Claude reports "Couldn't reach."

Claude rejects the connection when the hostname meets any of these conditions:

* Resolves to a private address in `10.0.0.0/8`, `172.16.0.0/12`, or `192.168.0.0/16`
* Resolves to a carrier-grade NAT address in `100.64.0.0/10`
* Resolves to a loopback or link-local address
* Resolves to a mix of public and non-public addresses, because every returned address must be globally routable
* Has no `A` record from public DNS. Connectors are IPv4-only, so a hostname that only publishes `AAAA` records can't be reached

These setups commonly produce a non-routable address:

* **Works in Claude Code or `curl` but not claude.ai**: the CLI and `curl` connect from your machine, while claude.ai connects from Anthropic's servers. If your hostname resolves differently inside and outside your network, known as split-horizon DNS, claude.ai may be getting a private IP
* **Dynamic DNS providers**: dynamic DNS hostnames often resolve to a home network behind NAT or carrier-grade NAT
* **Internal corporate DNS**: a hostname that resolves on your VPN won't resolve to a routable address from the public internet

**How to check:** Run `dig +short your-server.example.com` from a machine outside your network, or use a public DNS lookup service. Every returned address must be globally routable.
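
To label each address in the `dig` output, you can pipe it through a small filter. This is a minimal sketch: `check_ipv4` is a hypothetical helper name, and it covers only the ranges named in this section, so an `ok` label doesn't prove that Claude accepts the address.

```bash theme={null}
# check_ipv4 is a hypothetical helper. It reads `dig +short` output on stdin,
# labels each IPv4 address, and exits nonzero if any address is in a listed
# non-public range or if there is no IPv4 address at all.
check_ipv4() {
  awk -F. '
    # Only dotted-quad lines match, so CNAME lines from dig are skipped.
    /^[0-9]+\.[0-9]+\.[0-9]+\.[0-9]+$/ {
      seen = 1
      label = "ok"
      if ($1 == 10 || ($1 == 172 && $2 >= 16 && $2 <= 31) || ($1 == 192 && $2 == 168)) label = "private"
      else if ($1 == 100 && $2 >= 64 && $2 <= 127) label = "cgnat"
      else if ($1 == 127) label = "loopback"
      else if ($1 == 169 && $2 == 254) label = "link-local"
      if (label != "ok") bad = 1
      print $0, label
    }
    END {
      if (!seen) print "no A record"
      exit (bad || !seen)
    }'
}
```

Run it as `dig +short A your-server.example.com | check_ipv4`. One non-public address fails the whole check, because every returned address must be globally routable.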

**How to fix:** Expose your server through a publicly routable endpoint, such as a cloud host with a public IP, a public reverse proxy, or a tunnel. See [test a local server](/docs/connectors/building/testing#test-a-local-server) for the recommended tunnel setup.

### Firewall or WAF blocks traffic from Anthropic

If your hostname resolves correctly but a CDN, WAF, bot-management rule, or rate limiter in front of your server blocks the request, the connection fails before your application sees it.

**How to check:** Look for `403` or `429` responses in your edge or CDN logs that your application didn't generate, especially during a Connect attempt.
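
Grouping those responses by path can show which route the rule is blocking. The sketch below assumes your edge logs use the Common or Combined Log Format, where the path is field 7 and the status is field 9. `summarize_blocks` is a hypothetical name, and many CDNs export a different format that needs different field numbers.

```bash theme={null}
# summarize_blocks is a hypothetical helper. Assumption: stdin is in Common or
# Combined Log Format ($7 = request path, $9 = status code).
# It prints "count status path", with the most frequent entry first.
summarize_blocks() {
  awk '$9 == 403 || $9 == 429 { count[$9 " " $7]++ }
       END { for (key in count) print count[key], key }' | sort -rn
}
```

Run it as `summarize_blocks < edge-access.log`, where the file name is a placeholder, then compare the result with your application logs for the same time window.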

**How to fix:** Allowlist Anthropic's published outbound IP range in your WAF or CDN configuration, or exempt your MCP and OAuth paths from the blocking rule. The current range is on the [IP address reference](https://platform.claude.com/docs/en/api/ip-addresses) page.

### Your server URL redirects to a different host

If your registered MCP URL returns a `301`, `302`, `307`, or `308` redirect to a different host, such as apex to `www.`, region routing, or vanity domain to CDN, Claude drops the `Authorization` header on the redirect per standard HTTP client security behavior. The redirect target receives an unauthenticated request and returns `401`, and the connection fails with "Authorization with the MCP server failed."

The dropped `Authorization` header on a redirect also explains the common report "works in MCP Inspector or Claude Code CLI but not claude.ai." Local clients fail fast on a redirect, so the misconfiguration is visible immediately. claude.ai follows the redirect, drops the credential, and the failure surfaces later as an authorization error.

**How to check:** Run `curl -sI https://your-server.example.com/your-mcp-path` and look at the response status and `Location` header. If you see a `3xx` status pointing at a different host, that target is the URL you should register.
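
The same check can be scripted by comparing the host you registered with the host of the redirect target. This is a minimal sketch with hypothetical helper names (`host_of`, `check_redirect`). It compares hostnames only, ignores ports, and looks at the first hop.

```bash theme={null}
# host_of is a hypothetical helper that prints the lowercase hostname of a URL.
host_of() {
  printf '%s\n' "$1" | sed -E 's|^[A-Za-z]+://([^/:?#]+).*|\1|' | tr 'A-Z' 'a-z'
}

# check_redirect is a hypothetical helper. It sends a HEAD request without
# following redirects and returns 1 on a cross-host redirect or no response.
check_redirect() {
  curl -sI -o /dev/null -w '%{http_code} %{redirect_url}\n' "$1" | {
    read -r code target
    case "$code" in
      000) echo "no response"; return 1 ;;
      301|302|307|308) ;;
      *) echo "no redirect ($code)"; return 0 ;;
    esac
    if [ "$(host_of "$1")" = "$(host_of "$target")" ]; then
      echo "same-host redirect to $target"
    else
      echo "cross-host redirect: register $target"
      return 1
    fi
  }
}
```

Run it as `check_redirect https://your-server.example.com/your-mcp-path`. If the target redirects again, repeat the check on it until you reach a URL that doesn't.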

**How to fix:** Register the URL your server actually listens on, not a URL that redirects to it. Common culprits are apex-to-`www.` canonicalization, geographic or region routing, and vanity-domain-to-CDN redirects.

### OAuth discovery fails

If your server requires authentication, Claude performs OAuth discovery before it can connect. A discovery failure can surface as "Couldn't reach" even though your MCP endpoint itself is reachable, or as a sign-in that redirects to `/authorize` on your MCP server's host and fails there. The redirect happens when Claude can't read your [RFC 9728](https://www.rfc-editor.org/rfc/rfc9728) protected resource metadata and falls back to treating your MCP server's origin as the authorization server, so the browser opens a sign-in page that doesn't exist on your server. These are the most common causes:

* **Discovery metadata returns 404**: if your `401` response doesn't include a `WWW-Authenticate` header with a `resource_metadata` pointer, Claude looks for protected resource metadata and authorization server metadata at the standard `/.well-known/` paths on your MCP server's origin. If those paths return `404` and you haven't pointed Claude elsewhere, Claude can't locate your authorization server
* **No way to register a client**: Claude needs one of [RFC 7591 dynamic client registration](https://www.rfc-editor.org/rfc/rfc7591) (a `registration_endpoint` in your authorization server metadata), [Client ID Metadata Documents](/docs/connectors/building/authentication#dcr-and-cimd-details) (`"client_id_metadata_document_supported": true`), or a pre-registered client. Without any of these, Claude can't obtain a client identity. See [supported authentication types](/docs/connectors/building/authentication#supported-authentication-types)
* **Authorization server is on a different host than the MCP server**: Claude discovers protected resource metadata from your MCP server, then makes a second round of discovery requests against the authorization server host listed in `authorization_servers`. If that host is behind a different CDN or WAF, it must also be reachable from Anthropic's egress range. See [Serve discovery metadata](/docs/connectors/building/authentication#serve-discovery-metadata)
* **A proxy or hosting platform alters the discovery response**: a layer in front of your server can rename or drop the `WWW-Authenticate` header, or answer `403` on the `/.well-known/` paths before the request reaches your application. Check the response at the deployed edge with `curl` from a public network, not with a tool that runs inside your platform
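
For the first and last causes in this list, it helps to confirm that the `resource_metadata` pointer survives to the deployed edge. This sketch extracts it from raw response headers. `resource_metadata_url` is a hypothetical name, and it assumes the value is quoted on a single header line.

```bash theme={null}
# resource_metadata_url is a hypothetical helper. It reads HTTP response
# headers on stdin and prints the quoted resource_metadata value from the
# WWW-Authenticate header, or nothing if the header or parameter is missing.
resource_metadata_url() {
  tr -d '\r' |
    grep -i '^www-authenticate:' |
    sed -nE 's/.*resource_metadata="([^"]*)".*/\1/p'
}
```

From a public network, run `curl -s -o /dev/null -D - -X POST https://your-server.example.com/mcp | resource_metadata_url`. Empty output on a `401` means either your server doesn't send the pointer or a layer in front of it renamed or dropped the header.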

**How to check:** From a public network, request each discovery document:

```bash theme={null}
curl -i https://your-server.example.com/.well-known/oauth-protected-resource
curl -i https://your-server.example.com/.well-known/oauth-authorization-server
curl -i https://your-server.example.com/.well-known/openid-configuration
```

If your MCP endpoint includes a path component, such as `https://your-server.example.com/mcp`, append it to the well-known path: `/.well-known/oauth-protected-resource/mcp`.
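
The well-known segment goes between the origin and the path, which is easy to get backwards. This minimal sketch builds the URL. `prm_url` is a hypothetical name, and it assumes the MCP URL has no query string or fragment.

```bash theme={null}
# prm_url is a hypothetical helper. It prints the protected resource metadata
# URL for an MCP endpoint URL that has no query string or fragment.
prm_url() {
  local origin url_path
  origin=$(printf '%s\n' "$1" | sed -E 's|^([A-Za-z]+://[^/]+).*|\1|')
  url_path=${1#"$origin"}
  # Drop one trailing slash so "/" and "/mcp/" don't leave a dangling slash.
  printf '%s/.well-known/oauth-protected-resource%s\n' "$origin" "${url_path%/}"
}
```

For example, `curl -i "$(prm_url https://your-server.example.com/mcp)"` requests `https://your-server.example.com/.well-known/oauth-protected-resource/mcp`.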

The protected resource metadata should return `200` with valid JSON. For authorization server metadata, your server only needs to answer one of the two discovery endpoints. Claude tries `/.well-known/oauth-authorization-server` ([RFC 8414](https://www.rfc-editor.org/rfc/rfc8414)) first, then falls back to `/.well-known/openid-configuration` ([OpenID Connect Discovery 1.0](https://openid.net/specs/openid-connect-discovery-1_0.html)). A `404` on one is expected if the other returns `200`. Most hosted identity providers, including Auth0, Okta, Microsoft Entra, Keycloak, and Supabase Auth, only serve `/.well-known/openid-configuration`.

Unless you use pre-registered credentials, whichever authorization server metadata document resolves should advertise either a `registration_endpoint` (DCR) or `"client_id_metadata_document_supported": true` (CIMD). In a cross-host setup, send the protected resource request to your MCP server and the two authorization server requests to your authorization server's issuer host.
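
The sketch below fetches the metadata in the same fallback order and reports which capabilities it advertises. Both function names are hypothetical. It assumes an issuer URL with no path component, and it matches text instead of parsing JSON, so treat it as a quick check and not a validator.

```bash theme={null}
# fetch_as_metadata is a hypothetical helper. Assumption: $1 is an issuer URL
# with no path and no trailing slash. It tries RFC 8414, then OIDC discovery.
fetch_as_metadata() {
  curl -fsS "$1/.well-known/oauth-authorization-server" 2>/dev/null ||
    curl -fsS "$1/.well-known/openid-configuration"
}

# check_as_metadata is a hypothetical helper. It reads metadata JSON on stdin
# and prints yes or no for DCR, CIMD, and S256 PKCE.
check_as_metadata() {
  local json entry
  # Strip whitespace so the patterns don't depend on formatting.
  json=$(tr -d ' \t\r\n')
  # Each entry is "label=extended regular expression".
  for entry in \
    'DCR="registration_endpoint":"' \
    'CIMD="client_id_metadata_document_supported":true' \
    'S256="code_challenge_methods_supported":\[[^]]*"S256"'; do
    if printf '%s' "$json" | grep -Eq "${entry#*=}"; then
      echo "${entry%%=*}: yes"
    else
      echo "${entry%%=*}: no"
    fi
  done
}
```

Run it as `fetch_as_metadata https://auth.example.com | check_as_metadata`, where `auth.example.com` stands in for your issuer host. If both DCR and CIMD print `no`, Claude needs a pre-registered client.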

## Authorization with the MCP server failed

This error usually appears after the OAuth flow has started. These are the most common causes:

* **Issuer mismatch**: the `issuer` value in your authorization server metadata must match the issuer that signs your tokens. If your tokens come from a third-party identity provider but your metadata advertises a different issuer URL, validation can fail
* **Audience mismatch**: the [MCP authorization spec](https://modelcontextprotocol.io/specification/2025-11-25/basic/authorization#token-handling) requires your server to verify that each access token was issued for it. Claude sends the [RFC 8707](https://www.rfc-editor.org/rfc/rfc8707) `resource` parameter on authorization and token requests, set to the canonical form of your MCP server URL, including any path component. The canonical form has a lowercase scheme and host, no trailing slash, no fragment, and no default port. Your authorization server should issue tokens with that audience, and your MCP server should check `aud` against the canonical value rather than comparing byte for byte against the URL the user typed. Alternatively, use any audience-binding mechanism your token format supports, as long as it confirms the token was issued for your server and not another service
* **PKCE not supported**: Claude includes a PKCE `code_challenge` with `code_challenge_method=S256` in every authorization request. If your authorization server doesn't implement S256 PKCE, the flow fails at the token endpoint. The [MCP authorization spec](https://modelcontextprotocol.io/specification/2025-11-25/basic/authorization#authorization-code-protection) also requires authorization servers to advertise `"code_challenge_methods_supported": ["S256"]` so spec-compliant clients can verify support before starting the flow
* **Refresh failures**: use RFC 6749-compliant error codes when a refresh token expires. See [token refresh](/docs/connectors/building/authentication#token-refresh)
* **Slow token endpoint**: Claude waits up to 10 seconds for your `/token` response. If no response bytes arrive in that window, the flow fails at the token exchange even if your server eventually issues the token. Check the end-to-end latency of your token handler and any proxy or gateway in front of it. See [endpoint latency](/docs/connectors/building/authentication#endpoint-latency)
* **Your server URL redirects to a different host**: when the URL you registered redirects to another hostname, Claude drops the `Authorization` header as it follows the redirect, the redirect target returns `401`, and the connection fails with this message. See [Your server URL redirects to a different host](#your-server-url-redirects-to-a-different-host) for how to find and fix the redirect
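
You can reproduce two of these values locally: the canonical `resource` value and the S256 `code_challenge`. This is a minimal sketch with hypothetical function names. `canonical_resource` applies only the rules listed under **Audience mismatch** and assumes the URL has no query string or user info, so it may differ from Claude's own logic in edge cases. `pkce_s256` follows the RFC 7636 definition and assumes `openssl` is installed.

```bash theme={null}
# canonical_resource is a hypothetical helper: lowercase scheme and host,
# no fragment, no default port, no trailing slash. The path keeps its case.
canonical_resource() {
  local url scheme rest authority url_path
  url=${1%%#*}
  scheme=$(printf '%s' "${url%%://*}" | tr 'A-Z' 'a-z')
  rest=${url#*://}
  authority=${rest%%/*}
  url_path=${rest#"$authority"}
  authority=$(printf '%s' "$authority" | tr 'A-Z' 'a-z')
  case "$scheme" in
    https) authority=${authority%:443} ;;
    http) authority=${authority%:80} ;;
  esac
  printf '%s://%s%s\n' "$scheme" "$authority" "${url_path%/}"
}

# pkce_s256 is a hypothetical helper that prints
# BASE64URL(SHA256(code_verifier)) with the padding removed.
pkce_s256() {
  printf '%s' "$1" | openssl dgst -sha256 -binary | openssl base64 -A |
    tr '+/' '-_' | tr -d '='
}
```

For example, `canonical_resource 'HTTPS://Your-Server.Example.com:443/mcp/'` prints `https://your-server.example.com/mcp`, which is the value to compare with `aud`. Your token endpoint should compute the same digest as `pkce_s256` from the `code_verifier` it receives and compare it with the stored `code_challenge`.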

### Microsoft Entra ID rejects the resource value

If your authorization server is Microsoft Entra ID and the token request fails with `AADSTS9010010`, sometimes surfaced as `invalid_target`, Entra is rejecting the `resource` value Claude sends because it doesn't match any Application ID URI registered on your app. Claude sets `resource` to your MCP server URL, including the path. Entra issues a token when that value is listed under **Expose an API > Application ID URI**, which is `identifierUris` in the manifest, on the app registration that represents your protected API. The default `api://{client-id}` URI alone isn't sufficient here, because Claude sends the full MCP server URL as the resource value.

> [!NOTE]
>
> If your organization runs Claude Desktop on third-party inference, an administrator can [omit the resource parameter](/docs/third-party/claude-desktop/mcp-sign-in#omit-the-resource-parameter) instead of registering the URL.

**How to fix:** Register the MCP server URL on the API app registration:

**1. Open the API app registration**

In the [Microsoft Entra admin center](https://entra.microsoft.com), open the app registration that represents your protected API. If you have separate registrations for the OAuth client and the API, this is the API registration, not the client.

**2. Set the access token version**

Complete this step only if your MCP server URL is on a domain that your tenant hasn't verified, such as a vendor's hostname or `*.azurewebsites.net`. By default, Entra rejects such a URL while the app registration issues v1.0 access tokens, as described in [Microsoft's identifier URI restrictions](https://learn.microsoft.com/en-us/entra/identity-platform/identifier-uri-restrictions).

> [!WARNING]
>
> Setting the version to `2` changes the access tokens that every calling app gets for this API. First confirm that every service that validates them accepts v2.0 tokens, including your MCP server, whoever runs it. Among the differences in [Microsoft's access token claims reference](https://learn.microsoft.com/en-us/entra/identity-platform/access-token-claims-reference), `iss` changes and ends in `/v2.0`, `aud` is the API app's Application (client) ID, and `upn` is absent by default. If a service can't accept them, use a separate app registration, a custom domain, or `use_guid` instead. While the URL is registered, you can't return to v1.0 tokens without a tenant administrator's exemption from Microsoft's identifier URI restrictions.

Select **Manifest**, set `requestedAccessTokenVersion` in the `api` object to `2`, and select **Save** before you add the URL.

**3. Add the MCP server URL as an Application ID URI**

Under **Expose an API**, add your MCP server URL as an additional [Application ID URI](https://learn.microsoft.com/en-us/entra/identity-platform/quickstart-configure-app-expose-web-apis). The value must match exactly, including the path, without a trailing slash.

**4. Allow the API's token audiences**

If your server validates the token audience, such as through Azure App Service Authentication, add the API app's Application (client) ID and its `api://` URI to the allowed token audiences so your server accepts tokens issued for the API. If the app registration issues v1.0 tokens, also add the MCP server URL, because `aud` can then be that URL. This is the **Allowed token audiences** setting, not **Allowed client applications**, which is a different list.

**5. Confirm the client's API permission**

If the OAuth client and the API are separate app registrations, confirm the client has an admin-consented API permission for the scope your API exposes.
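
After these steps, you can decode an issued access token to see which `aud`, `iss`, and `ver` values your server receives. This is a debugging sketch with hypothetical function names. It assumes the token is an unencrypted JWT, handles only string-valued claims, and doesn't verify the signature.

```bash theme={null}
# jwt_payload is a hypothetical helper. It prints the decoded payload of a JWT
# and does NOT verify the signature, so use it for inspection only.
jwt_payload() {
  local segment
  # Take the middle segment and map base64url characters back to base64.
  segment=$(printf '%s' "$1" | cut -d. -f2 | tr '_-' '/+')
  # JWT segments omit padding, so restore it before decoding.
  case $((${#segment} % 4)) in
    2) segment="$segment==" ;;
    3) segment="$segment=" ;;
  esac
  printf '%s' "$segment" | base64 -d
}

# jwt_claim is a hypothetical helper that prints one string-valued claim.
# It prints nothing if the claim is missing or isn't a string.
jwt_claim() {
  jwt_payload "$1" | sed -nE "s/.*\"$2\": *\"([^\"]*)\".*/\1/p"
}
```

Run `jwt_claim "$TOKEN" aud`, where `TOKEN` is a placeholder variable, and confirm the value is in your allowed token audiences. An access token is a credential, so decode it locally and keep it out of issue reports.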

> [!NOTE]
>
> To keep the API app registration on v1.0 tokens, use one of these options instead:
>
> * **Separate app registration**: if your MCP server accepts v2.0 tokens, create an app registration for it alone, expose a scope on it, follow these steps there, and have clients request that scope
> * **Custom domain**: serve the MCP server from a custom domain verified in your tenant and register that URL
> * **`use_guid`**: add the `aud` optional claim with the `use_guid` property before you add the URL, as described in Microsoft's [Secure a Model Context Protocol (MCP) server with Microsoft Entra ID](https://learn.microsoft.com/en-us/entra/agent-id/secure-mcp-server-with-entra-id). `aud` then becomes the API app's Application (client) ID in every access token, so first confirm that every service that validates these tokens accepts that ID.

If the OAuth flow completes successfully on your server, meaning you see the token issued in your logs, but the connection still fails, file a [GitHub issue](https://github.com/anthropics/claude-ai-mcp/issues) with the `ofid_` reference ID and the timestamps from your server's OAuth logs.

## Unexpected error while invoking tool

This error, followed by the name of the tool, appears when your connector shows as connected and signed in but one of its tool calls fails. Claude's tool call reached your server, and your server returned an error result for it. A failed tool call isn't a connection failure, so there is no `ofid_` reference ID for it.

**How to check:** Compare the failing call inside and outside Claude:

**1. Run the call in MCP Inspector**

Run the same tool call against your server in [MCP Inspector](https://modelcontextprotocol.io/docs/tools/inspector) and compare the result with the error Claude reports.

**2. Check your server's logs**

Find the tool handler's error in your server's logs at the time of the failure, and determine whether the failure affects every user of your connector or only one account.
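
When you compare results, it helps to know which kind of error your server returned. MCP reports a failure inside the tool as a result with `isError` set to `true`, and a protocol-level failure as a JSON-RPC `error` object. This sketch sorts a captured `tools/call` response into those cases. `classify_tool_response` is a hypothetical name, and it matches text instead of parsing JSON, so nested data that reuses these keys can mislead it.

```bash theme={null}
# classify_tool_response is a hypothetical helper. It reads one JSON-RPC
# response to tools/call on stdin and prints a label for it.
classify_tool_response() {
  local body
  # Strip whitespace so the patterns don't depend on formatting.
  body=$(tr -d ' \t\r\n')
  case "$body" in
    *'"isError":true'*) echo "tool execution error" ;;
    *'"result":'*) echo "success" ;;
    *'"error":'*) echo "protocol error" ;;
    *) echo "unrecognized response" ;;
  esac
}
```

Save the response to a file and run `classify_tool_response < response.json`, where the file name is a placeholder. A tool execution error usually points at your handler, while a protocol error usually points at request handling, such as an unknown tool name.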

If neither step reveals the cause, [report the problem](#report-the-problem-to-anthropic) with the tool name and the time of the failure.

## Diagnostic checklist

The checklist covers every cause on this page in the order Claude encounters them during a connection. Run through it before filing an issue.

**1. Public DNS resolution**

From a network outside your own, confirm `dig +short your-server.example.com` returns at least one address and that every address it returns is globally routable.

**2. Public reachability**

From a public network, confirm `curl -i https://your-server.example.com/your-mcp-path` returns a response. A `401` or `405` is fine, but a timeout or refused connection is not.

**3. No redirect**

Run `curl -sI https://your-server.example.com/your-mcp-path` and confirm the response is not a `3xx` redirect to a different host. If it is, register the redirect target instead.

**4. No WAF block**

Check your edge logs for `403` or `429` responses. Allowlist Anthropic's published egress range if needed. See the [IP address reference](https://platform.claude.com/docs/en/api/ip-addresses).

**5. Discovery metadata**

Confirm `/.well-known/oauth-protected-resource` returns `200` with valid JSON, and that at least one of `/.well-known/oauth-authorization-server` and `/.well-known/openid-configuration` does the same. The authorization server metadata should advertise `"code_challenge_methods_supported": ["S256"]`. Unless you use pre-registered credentials, it should also include a `registration_endpoint` (DCR) or advertise `"client_id_metadata_document_supported": true` (CIMD).

**6. Cross-host hint**

If your authorization server is on a different host than your MCP server, confirm your protected resource metadata's `authorization_servers` field points at it, and that the authorization server's host is reachable from Anthropic's egress range and answers `/.well-known/openid-configuration` or `/.well-known/oauth-authorization-server`. See [Serve discovery metadata](/docs/connectors/building/authentication#serve-discovery-metadata).

**7. Collect the reference ID**

Reproduce the failure and copy the `ofid_` value from the error URL, then [report the problem](#report-the-problem-to-anthropic) with it.
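
The HTTP status checks in this list can be gathered in one pass. This is a minimal sketch with hypothetical function names and an assumed 10-second timeout. It assumes an issuer URL with no path component and reports status codes only. Because it runs from your machine, it can't show whether a WAF treats Anthropic's traffic differently.

```bash theme={null}
# status_of is a hypothetical helper that prints the HTTP status of a GET
# request. curl prints 000 when it gets no response. The timeout is assumed.
status_of() {
  curl -s -o /dev/null -m 10 -w '%{http_code}' "$1" || true
}

# run_checklist is a hypothetical helper.
# $1 = MCP endpoint URL, $2 = issuer URL (no path, no trailing slash).
run_checklist() {
  local origin url_path code doc
  origin=$(printf '%s\n' "$1" | sed -E 's|^([A-Za-z]+://[^/]+).*|\1|')
  url_path=${1#"$origin"}

  code=$(status_of "$1")
  case "$code" in
    000) echo "endpoint: no response" ;;
    3??) echo "endpoint: redirect ($code), check the Location host" ;;
    403|429) echo "endpoint: possible WAF block ($code)" ;;
    *) echo "endpoint: responded ($code)" ;;
  esac

  # The MCP path is appended to the protected resource well-known path.
  code=$(status_of "$origin/.well-known/oauth-protected-resource${url_path%/}")
  echo "oauth-protected-resource: $code"

  # Only one of these two documents needs to return 200.
  for doc in oauth-authorization-server openid-configuration; do
    echo "$doc: $(status_of "$2/.well-known/$doc")"
  done
}
```

Run it from a public network as `run_checklist https://your-server.example.com/mcp https://auth.example.com`, where `auth.example.com` stands in for your issuer host. If both roles share a host, pass that origin as the second argument.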

## Report the problem to Anthropic

If the checklist doesn't find the cause, report the failure on the [`anthropics/claude-ai-mcp` issue tracker](https://github.com/anthropics/claude-ai-mcp/issues). When a connection or sign-in fails on claude.ai, the error message and the page URL include a reference ID that starts with `ofid_`, for example:

```text theme={null}
.../customize/connectors?step=start_error&flow_id=ofid_d32594c73257a651
```

Include that ID, your server URL, and what your server-side logs show during the attempt. The ID lets Anthropic trace the exact failure on its side, and it's time-limited, so report soon after the failure. For a tool-call failure there's no reference ID; include the tool name, the time of the failure in UTC, and the connector URL instead.
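
A short helper can pull the ID out of the error URL and start the report. This sketch uses hypothetical function names and an illustrative layout, and it assumes the characters after `ofid_` are alphanumeric, as in the example URL.

```bash theme={null}
# flow_id_of is a hypothetical helper that prints the first ofid_ value in a
# URL. Assumption: the ID is alphanumeric after the prefix.
flow_id_of() {
  printf '%s\n' "$1" | grep -o 'ofid_[A-Za-z0-9]*' | head -n 1
}

# report_header is a hypothetical helper. $1 = error URL, $2 = server URL.
# The timestamp is the current UTC time, so run it right after the failure.
report_header() {
  echo "Reference ID: $(flow_id_of "$1")"
  echo "Server URL: $2"
  echo "Time (UTC): $(date -u +%Y-%m-%dT%H:%M:%SZ)"
}
```

Quote the error URL when you pass it, because the shell treats an unquoted `&` as an operator.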

## Related resources

* [Authentication for connectors](/docs/connectors/building/authentication): OAuth requirements and supported auth types
* [Lazy authentication](/docs/connectors/building/lazy-authentication): the `401` and `WWW-Authenticate` discovery handshake
* [Test your connector](/docs/connectors/building/testing): how to test your server before publishing
* [IP address reference](https://platform.claude.com/docs/en/api/ip-addresses): Anthropic's published IP ranges for allowlisting