# Decide what to include in your plugin
Source: https://claude.com/docs/connectors/building/what-to-build

Decide which pieces your Claude plugin needs (an MCP connector backed by a server you host, skills, commands, agents, or UI) and how to list them together.

When you build for people who use Claude, you build a plugin. A plugin can package any combination of these pieces:

* An MCP connector that gives Claude access to your product
* Skills that teach Claude your workflows
* Commands and agents
* Interactive UI on the connector

You don't need every piece: a plugin with only a connector, or only skills, is complete.

This page is for developers deciding which of those pieces their plugin needs. Once you've decided, [Plugin structure and testing](/docs/plugins/build), [Build an MCP server for Claude](/docs/connectors/building/index), and [Publish to the directory](/docs/directory/publish) cover the work.

> [!NOTE]
>
> * If you're choosing what to add to your own Claude rather than what to build, see [Connectors, skills, and plugins](/docs/extend/overview), which compares the three from the user's side
> * If you're building for your own organization and not listing publicly, the same decisions apply, and you distribute the result as a [custom connector](/docs/connectors/custom/add-unlisted#add-a-connector-by-url) and an [organization plugin](/docs/plugins/admin) instead of through the directory

## Reach your product with an MCP connector

Include an MCP connector when Claude needs to read from or act in your product or data. The connector points at a remote MCP server that you build and host, with [OAuth sign-in](/docs/connectors/building/authentication) if your tools act on the user's own account. [Build an MCP server for Claude](/docs/connectors/building/index) covers the server, and [Build your first MCP server for Claude](/docs/connectors/building/quickstart) is the place to start if you haven't written one.

Once the server is live, people can use your product in chat on web, desktop, and mobile, in Cowork, and in Claude Code. Tools you add to the server later reach every plugin that references it without a new plugin release.
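
New tools need no plugin release because the plugin holds a reference to the server, and the server reports its own tool list. This minimal sketch models that with an in-memory handler for MCP's `tools/list` request. The tool names, schemas, and helper functions are hypothetical, and a real server would also handle transport, initialization, and authentication.

```python
import json

# Hypothetical in-memory registry standing in for the server you host.
TOOLS = {}


def register_tool(name, description, input_schema):
    """Add a tool definition to the registry (hypothetical helper)."""
    TOOLS[name] = {
        "name": name,
        "description": description,
        "inputSchema": input_schema,
    }


def handle_request(raw):
    """Answer a JSON-RPC request; this sketch only supports tools/list."""
    request = json.loads(raw)
    response = {"jsonrpc": "2.0", "id": request["id"]}
    if request["method"] == "tools/list":
        response["result"] = {"tools": list(TOOLS.values())}
    else:
        response["error"] = {"code": -32601, "message": "Method not found"}
    return json.dumps(response)


def list_tool_names():
    """Play the client: ask the server which tools it currently offers."""
    raw = json.dumps({"jsonrpc": "2.0", "id": 1, "method": "tools/list"})
    reply = json.loads(handle_request(raw))
    return [tool["name"] for tool in reply["result"]["tools"]]


# Hypothetical tools: one at launch, one added to the server later.
register_tool("search_tickets", "Find tickets by keyword", {"type": "object"})
before = list_tool_names()
register_tool("close_ticket", "Close a ticket by ID", {"type": "object"})
after = list_tool_names()

print(before)  # ['search_tickets']
print(after)  # ['search_tickets', 'close_ticket']
```

The client side is identical for both calls; only the server's registry changed.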

A plugin can reference remote and local MCP servers, and more than one of each. A remote server reaches users on every surface. A local server runs only in Claude Code and in Cowork sessions that run on the user's computer in the desktop app. It doesn't run in chat, so most plugins reference remote servers.
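
As a rough sketch, here is one remote and one local entry side by side, with the surfaces each reaches. It assumes an `mcpServers` map where remote entries carry a `url` and local entries carry a `command`. The server names, URL, script, and `surfaces` helper are hypothetical, so check the plugin structure docs for the exact format.

```python
# Assumed config shape; names, URL, and script path are hypothetical.
mcp_config = {
    "mcpServers": {
        "acme-api": {"type": "http", "url": "https://mcp.example.com/mcp"},
        "acme-local": {"command": "python3", "args": ["server.py"]},
    }
}


def surfaces(entry):
    """Return where a server entry is usable (hypothetical helper)."""
    if "url" in entry:
        # Remote servers reach every surface.
        return ["chat", "Cowork", "Claude Code"]
    # Local servers run in Claude Code and in Cowork on the user's computer, not in chat.
    return ["Cowork on the user's computer", "Claude Code"]


reach = {name: surfaces(entry) for name, entry in mcp_config["mcpServers"].items()}
for name, places in reach.items():
    print(f"{name}: {', '.join(places)}")
```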

If you already have a public API or CLI that Claude can use directly, the plugin can leave the connector out: its skills teach Claude to use that API or CLI instead.
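
A connector-free plugin might look like this sketch, where the only functional piece is a skill describing CLI calls. The `acme` CLI, its subcommands, and the plugin name are hypothetical, and the file paths and frontmatter fields are assumptions to confirm against the plugin structure docs.

```python
import json

# Hypothetical skill that teaches Claude a hypothetical `acme` CLI.
SKILL = """\
---
name: acme-cli
description: Use when the user asks about Acme tickets
---

1. Run `acme tickets list --status open` to see open tickets.
2. Run `acme tickets show <id>` before summarizing a ticket.
3. Ask the user to confirm before running `acme tickets close <id>`.
"""

# Assumed layout, as a map of relative path to file contents.
plugin_files = {
    ".claude-plugin/plugin.json": json.dumps({"name": "acme"}, indent=2),
    "skills/acme-cli/SKILL.md": SKILL,
}

# No MCP config file is present, so the plugin references no server.
has_connector = ".mcp.json" in plugin_files
print(has_connector)  # False
```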

## Teach Claude your workflows with skills

Include skills when you want Claude to use your product the way it's meant to be used, regardless of how each user happens to prompt. A connector on its own leaves Claude to infer your workflow from tool names. Skills are where you spell out the sequence of steps, the defaults, and what good output looks like.
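
One way to cover all three is to give each its own section in the skill. This sketch renders such a file, assuming a Markdown skill with `name` and `description` frontmatter. The section headings, the `render_skill` helper, and the tool names are hypothetical.

```python
def render_skill(name, description, steps, defaults, good_output):
    """Build skill text with steps, defaults, and an output standard (hypothetical helper)."""
    # Assumed frontmatter fields: name and description.
    lines = ["---", f"name: {name}", f"description: {description}", "---", ""]
    lines.append("## Steps")
    lines += [f"{i}. {step}" for i, step in enumerate(steps, start=1)]
    lines += ["", "## Defaults"]
    lines += [f"- {key}: {value}" for key, value in defaults.items()]
    lines += ["", "## Good output", good_output]
    return "\n".join(lines) + "\n"


# Hypothetical workflow built on hypothetical connector tools.
skill = render_skill(
    name="triage-tickets",
    description="Use when the user asks to triage support tickets",
    steps=[
        "Call search_tickets for open tickets.",
        "Group the results by severity.",
        "Ask before calling close_ticket.",
    ],
    defaults={"Time range": "last 7 days", "Sort order": "severity, then age"},
    good_output="A table with ticket ID, severity, owner, and next action.",
)
print(skill)
```

The ordering, the confirmation step, and the defaults are all things Claude couldn't infer from the tool names alone.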

A connector with a few well-named tools that Claude can use without guidance may not need skills. You can't submit a skill to the directory on its own, so skills reach the directory only as part of a plugin.

## Add commands, agents, and UI

Commands, agents, and UI are optional pieces, and each fits a particular need:

* **Commands**: named actions people run themselves, such as `/your-plugin:weekly-report`, for tasks they start deliberately rather than describe
* **Agents**: specialists Claude can delegate part of a task to. Cowork and Claude Code run them. Chat skips them except in a conversation with the [unified Claude experience](https://support.claude.com/en/articles/16761823-claude-cowork-and-chat-are-one-claude). [Plugin feature support across platforms](/docs/plugins/platform-support) lists where they run
* **An MCP App**: interactive UI that your connector shows in the conversation, such as a form or a chart. [Add interactive UI with MCP Apps](/docs/connectors/building/mcp-apps/getting-started) covers building one
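
To contrast a command with an agent, this sketch defines one of each and derives the name a person would type. It assumes both are Markdown files with frontmatter, in `commands/` and `agents/` folders, and that the command name comes from the file name. The file contents, the `data-checker` agent, and the `invocations` helper are hypothetical.

```python
from pathlib import PurePosixPath

PLUGIN_NAME = "your-plugin"

# Assumed layout and frontmatter; file contents are hypothetical.
files = {
    "commands/weekly-report.md": (
        "---\ndescription: Build this week's report\n---\n\n"
        "Summarize activity from the last 7 days.\n"
    ),
    "agents/data-checker.md": (
        "---\nname: data-checker\n"
        "description: Checks report figures against source data\n---\n\n"
        "Verify each figure and list any mismatches.\n"
    ),
}


def invocations(plugin_name, paths):
    """List the slash commands people can type (hypothetical helper)."""
    # Agent files are skipped: Claude delegates to agents instead.
    return [
        f"/{plugin_name}:{PurePosixPath(path).stem}"
        for path in paths
        if PurePosixPath(path).parts[0] == "commands"
    ]


print(invocations(PLUGIN_NAME, files))  # ['/your-plugin:weekly-report']
```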

## Package and list the plugin

Most plugins for a product include both an MCP connector and skills: the connector so Claude can reach the product, and the skills so Claude uses it the way you intend. Everything in the plugin is packaged together, so one listing gives people all of it.
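
A minimal sketch of that common case writes a connector entry and one skill into a single folder. The file paths and JSON fields are assumptions, and the plugin name, URL, skill, and `write_plugin` helper are hypothetical. The plugin structure docs define the actual layout.

```python
import json
import tempfile
from pathlib import Path


def write_plugin(root, name, server_url, skills):
    """Write a manifest, a connector entry, and skills (hypothetical helper)."""
    # Assumed file names and JSON fields.
    files = {
        ".claude-plugin/plugin.json": json.dumps({"name": name}, indent=2),
        ".mcp.json": json.dumps(
            {"mcpServers": {name: {"type": "http", "url": server_url}}}, indent=2
        ),
    }
    for skill_name, text in skills.items():
        files[f"skills/{skill_name}/SKILL.md"] = text

    for relative, contents in files.items():
        path = root / relative
        path.parent.mkdir(parents=True, exist_ok=True)
        path.write_text(contents, encoding="utf-8")


# Hypothetical skill text.
triage = "---\nname: triage-tickets\ndescription: Triage open tickets\n---\n"

with tempfile.TemporaryDirectory() as tmp:
    root = Path(tmp)
    write_plugin(root, "acme", "https://mcp.example.com/mcp", {"triage-tickets": triage})
    written = sorted(
        p.relative_to(root).as_posix() for p in root.rglob("*") if p.is_file()
    )

print(written)
```

The folder carries the server's URL, not the server itself, which stays on your own hosting.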

When you list the plugin, make two submissions: the plugin as a plugin bundle and the server as an MCP connector. Submitting the server as a connector gives your organization the connector's listing and dashboard, and lets you pair the two listings. [Submit your plugin, and your MCP server as a connector](/docs/directory/publish#submit-your-plugin-and-your-mcp-server-as-a-connector) explains the pairing.

The diagram shows what the server and the plugin each give people. The server gives them your connector. The plugin adds your skills and points to that same server.

![Diagram in two columns. Left, what you ship: 1, a remote MCP server you host, with your tools; 2, a plugin holding a connector entry with your server's URL and skills that teach Claude how to use your product. Right, what people get: your connector, so Claude can reach your product, and your skills, so Claude uses it the way you intend, in Chat, Cowork, and Claude Code. Three straight arrows: from the server across to your connector, labeled people connect to it; from the plugin's connector entry up to the server, labeled points to the same server; and from the plugin's skills across to your skills, labeled people add the plugin.](https://mintcdn.com/claude-ai/-njlLvrWxFCRdJVz/images/extend/what-you-ship.svg?fit=max\&auto=format\&n=-njlLvrWxFCRdJVz\&q=85\&s=532adf863a7d27314b67c68b561ee94d)

In a plugin, you reference a remote MCP server by URL. If a user has both your directory connector and your plugin installed, Claude sees one set of tools, because the plugin and the connector point at the same server.
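
One way to picture this is to treat the server URL as the identity of a tool set. The sketch is a mental model under that assumption, not how Claude implements the matching, and the URL, tool names, and `visible_tools` helper are hypothetical.

```python
# Hypothetical server and the tools it exposes.
SERVER_URL = "https://mcp.example.com/mcp"
TOOLS_BY_SERVER = {SERVER_URL: ["search_tickets", "close_ticket"]}


def visible_tools(installed):
    """Collect tools once per distinct server URL (hypothetical helper)."""
    # dict.fromkeys drops repeated URLs while keeping install order.
    urls = dict.fromkeys(url for _source, url in installed)
    return [tool for url in urls for tool in TOOLS_BY_SERVER[url]]


# The directory connector and the plugin both point at the same server.
installed = [("directory connector", SERVER_URL), ("plugin", SERVER_URL)]
print(visible_tools(installed))  # ['search_tickets', 'close_ticket']
```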

If your plugin references an MCP URL that isn't in the directory, the user first adds it as a custom connector from the plugin's page, and the connector is labeled as custom. On Team and Enterprise plans, an Owner adds the connector for the organization, and members then connect with their own accounts.

## Next steps

* [Plugin structure and testing](/docs/plugins/build): write the folder that packages your connector, skills, and other pieces so it installs on every surface
* [Build an MCP server for Claude](/docs/connectors/building/index): implement the server and its authentication, and test it against Claude
* [Publish to the directory](/docs/directory/publish): submit the plugin, and its MCP server as a connector, from the [developer portal](https://claude.ai/directory/manage). Anyone on a paid Claude plan can submit; on Team and Enterprise plans, an Owner submits